# Working in this repository

Context for contributors on how this SDK is put together, plus the things reviews most often come back to. Setup instructions live in [CONTRIBUTING.md](CONTRIBUTING.md).

## Overview

- The official Ruby SDK for the Claude API (the `anthropic` gem). Much of it is produced via code generation from the OpenAPI spec, with hand-written helpers (`lib/anthropic/helpers/**`: streaming, tools, input schemas, platform clients), credentials, middleware and examples layered on top.
- Generated files are safe to edit. New generator output is git-merged with custom changes rather than overwriting them, so fix things where they live; a collision is just a merge conflict.
- Fix things upstream first wherever you can, before reaching for custom code. A missing parameter, an out-of-date doc string, or a response the models can't represent (a missing required field, an unknown enum member, a nullability mismatch) belongs in the OpenAPI spec. Broken generated infrastructure (`lib/anthropic/internal/**`: transport, retries, SSE and multipart handling, coercion) belongs in the generator, and fixing it there is preferred over a local patch.
- PRs target the default branch (`main` on the public repo). `next` belongs to release automation: don't open PRs against it or push to it, because a commit that lands there outside the release flow breaks the sync. Rebase onto the current default branch before asking for review; a stale base shows up as unrelated "changed" files.
- `lib/anthropic/version.rb`, `.release-please-manifest.json`, the gem's own entry in `Gemfile.lock`, the `README.md` version block and `CHANGELOG.md` are written by release automation.

## Build, test, lint

- `./scripts/bootstrap` installs the bundle. `./scripts/test` starts the mock API server (`./scripts/mock`, needs Node) and runs the suite; a single file runs with `bundle exec rake test TEST=test/anthropic/…_test.rb`. Run `./scripts/lint` before pushing (it is exactly what CI runs).
- Format only the files you touched, e.g. `bundle exec rubocop -a <files>`. CI doesn't check formatting, so a whole-tree `./scripts/format` also reflows long lines and restyles `rbi/`/`sig/` files you never opened.
- Lint is rubocop plus `steep check` (RBS) plus Sorbet. The Sorbet step is `srb typecheck --dir examples`, so CI type-checks the examples on top of `rbi/`. A bare `bundle exec srb tc` never looks at `examples/`, which is how "green locally, red in CI" has happened; use the `--dir examples` form after touching examples or any signature they use. Rubocop runs with `Layout/LineLength` excluded, so line length never fails CI; trailing whitespace (easy to pick up while resolving a sync conflict) and missing parentheses do.
- Only the generated `ResourceTest` suites under `test/anthropic/resources/**` need the mock server (port 4010, or `TEST_API_BASE_URL`); `APIConnectionError`s there mean the mock isn't running. Everything else runs offline against WebMock: helper, credentials, middleware and client tests, plus the hand-written `resources/messages/streaming_test.rb` and `resources/beta/messages/streaming_test.rb` that sit inside that directory.
- Live tests against real cloud providers only run with `ANTHROPIC_LIVE=1`. The Bedrock/AWS unit tests read ambient AWS state (`AWS_*` variables and `~/.aws` profiles), so if they fail locally on region, profile or credential lookup, run them with `AWS_*` unset and `AWS_CONFIG_FILE=/dev/null AWS_SHARED_CREDENTIALS_FILE=/dev/null`.
- CI's `./scripts/detect-breaking-changes` restores the release base's generated tests and `client_test.rb` and re-runs `./scripts/lint` over them. Nothing in lint type-checks `test/`, though, so it will not notice a removed or renamed method or keyword. Treat public-surface removals as a review item: deprecate first (a forwarding alias plus `warn(…, category: :deprecated)`) and remove later, in step with the other SDKs.
- The gem supports Ruby 3.2+, and users also run it on Ruby 4 (Prism) and JRuby, which CI doesn't cover. Both have broken on load-time edge cases before (bytecode precompilation of unusual syntax, constant resolution during `require`), so keep load-time code boring and take reports from those runtimes seriously.
- Examples are executable scripts (`#!/usr/bin/env ruby`, `# frozen_string_literal: true`, a `# typed:` sigil, `require_relative "../lib/anthropic"`), linted and type-checked with everything else. Match the sigil of neighbouring examples of the same kind:
  - Client and streaming examples are `typed: strong`.
  - The tool runner examples are `typed: true`.
  - The other `BaseModel`/`BaseTool` DSL examples (tools, structured output, input schemas) can't type-check today and stay `typed: false` or unsigilled, where Sorbet checks little beyond syntax and constant names.
- New user-facing helpers usually come with an example and a `helpers.md` section, using a current public model id like the neighbouring examples. User documentation beyond `helpers.md` lives outside this repo (see CONTRIBUTING.md), so say in the PR what needs documenting.
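
One way to isolate the Bedrock/AWS unit tests from ambient AWS state is to build the child environment explicitly. A minimal sketch; `aws_isolated_env` is a hypothetical helper, not something the repo ships:

```ruby
# frozen_string_literal: true

# Hypothetical helper: builds an env hash to pass to `Kernel#system`/`spawn`.
def aws_isolated_env(env = ENV.to_h)
  # A nil value tells `system` to unset that variable in the child process.
  unset = env.keys.grep(/\AAWS_/).to_h { [_1, nil] }

  # Point both profile files at an empty file so `~/.aws` isn't read.
  unset.merge(
    "AWS_CONFIG_FILE" => "/dev/null",
    "AWS_SHARED_CREDENTIALS_FILE" => "/dev/null"
  )
end
```

Pass the result as the first argument, e.g. `system(aws_isolated_env, "bundle", "exec", "rake", "test", "TEST=test/anthropic/…_test.rb")`.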
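
The deprecate-first step for a renamed public method might look like this sketch, where the class and both method names are hypothetical:

```ruby
# frozen_string_literal: true

# Hypothetical class and method names, for illustration only.
class ExampleHelper
  # The new public name.
  def collect(items, separator: "")
    items.join(separator)
  end

  # @deprecated Use {#collect} instead.
  def gather(...)
    # Printed only when deprecation warnings are enabled,
    # e.g. `Warning[:deprecated] = true` or `ruby -W:deprecated`.
    warn("ExampleHelper#gather is deprecated; use #collect", category: :deprecated)
    collect(...)
  end
end
```

A bare `alias_method` has nowhere to put the warning, hence the forwarding method; `...` carries positional, keyword and block arguments across unchanged.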

## Types and signatures

- Generated code exists three times: Ruby with YARD docs in `lib/`, Sorbet in `rbi/`, RBS in `sig/`. Solargraph reads the YARD, Sorbet/Tapioca the `.rbi`, Steep and ruby-lsp the `.rbs`. No tool compares either signature set with `lib/` (`steep check` validates `sig/` on its own; Sorbet reads `rbi/` and `examples/`), so agreement is kept by review, which regularly catches a keyword present in `lib/` but missing from a signature, or a documented block signature that doesn't match what the code yields. `.rbi` files repeat the YARD prose; `.rbs` files carry none. Not every hand-written helper has all three yet: update whichever surfaces exist for the thing you touch, and give new public helpers all three.
- Sorbet has no literal types, so API enums are branded `Symbol` aliases with constants (`Anthropic::StopReason::TOOL_USE`, `Anthropic::Models::AnthropicBeta::*`). In Sorbet-checked files (the typed examples), `message.stop_reason == :tool_use` is an error (an always-false comparison). Sorbet also never narrows through `case … in`, and under `typed: strong` it rejects that form outright as an untyped branch. Narrow with `case … when Klass`, `content.grep(Anthropic::Models::ToolUseBlock)` or `is_a?`, and compare enum values against the constants.
- Public value objects are plain classes with explicit readers declared in all three surfaces (`Anthropic::APIRequest`/`APIResponse`) rather than `Data.define`/`Struct`, whose synthesized members LSPs and both checkers can't see.
- Sorbet upgrades have turned previously valid `.rbi` output into errors for downstream Tapioca users before; if the lockfile's `sorbet` moves, run the full `rake typecheck` and fix `rbi/` in the same PR.
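
A rough sketch of those narrowing forms, using plain classes with explicit readers. Everything under `Sketch` is a hypothetical stand-in for the generated models and enum constants, so it shows the shape of the code rather than the real types:

```ruby
# frozen_string_literal: true

# Hypothetical stand-ins for the generated models and enum constants.
module Sketch
  module StopReason
    TOOL_USE = :tool_use
    END_TURN = :end_turn
  end

  class TextBlock
    # @return [String]
    attr_reader :text

    def initialize(text:)
      @text = text
    end
  end

  class ToolUseBlock
    # @return [String]
    attr_reader :name

    def initialize(name:)
      @name = name
    end
  end

  # Narrows by class with `case … when` instead of `case … in`.
  def self.describe(block)
    case block
    when TextBlock then "text: #{block.text}"
    when ToolUseBlock then "tool: #{block.name}"
    else "other"
    end
  end

  # Compares against the constant rather than a bare `:tool_use`, then narrows with `grep`.
  def self.tool_names(content, stop_reason)
    return [] unless stop_reason == StopReason::TOOL_USE

    content.grep(ToolUseBlock).map(&:name)
  end
end
```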

## Code organization

- `Anthropic::Helpers::*` holds the hand-written features, and the short public names are alias shims at the top of `lib/anthropic/` (`streaming.rb` → `Anthropic::Streaming`, `bedrock.rb` → `Anthropic::BedrockClient`, `vertex.rb`, `aws.rb`, `bedrock_mantle.rb`, `google_cloud.rb`, `foundry.rb`, `input_schema.rb`, `mcp.rb`). A new public helper gets a shim, its rbi/rbs, and a `helpers.md` mention.
- `lib/anthropic.rb` is one explicit `require_relative` list (there is no autoload, and users `require "anthropic"` themselves), so new files go there in dependency order. A newly used stdlib goes into `manifest.yaml`; the Steepfile loads each entry as an RBS library, so a stdlib without RBS signatures also goes in its exclusion list or `steep check` fails. When a codegen sync conflicts in `lib/anthropic.rb`, keep every hand-written `require_relative` and take the generated side as it is, its removals as well as its additions, then check that `bundle exec ruby -e 'require "./lib/anthropic"'` still loads.
- The runtime tier (`lib/anthropic/internal/**`) stays provider-agnostic and dependency-free: the gem ships its own Net::HTTP transport, multipart writer and SSE decoder so it can stream in both directions without pinning an HTTP stack on applications.
  - Runtime dependencies are the four range-pinned gems in the gemspec (exercised across versions by `dependency-versions.yml`).
  - Optional integrations (`aws-sdk-bedrockruntime`/`aws-sdk-core`, `googleauth`, `mcp`) are required lazily inside the helper that needs them, with an error naming the gem to add.
  - Provider-specific decoding such as Bedrock's binary event-stream lives in `helpers/bedrock/`, applied from that client's `provider_middleware`.
- Much of the code has twins, and a fix usually needs applying to every one of them (a streaming-header fix once landed in the generated `stream_raw` and missed the hand-written `stream` beside it). A shared piece (`Helpers::Messages`, `AWSAuth`) beats parallel copies.
  - A lot of logic exists twice, GA and beta (`resources/messages.rb`/`resources/beta/messages.rb`, the `Models::X | Models::BetaX` arms in `MessageStream`, the GA and beta `resources/**/streaming_test.rb` suites).
  - Some entry points come in fours (`create`/`stream`/`stream_raw`/`count_tokens`).
  - The platform clients (`helpers/{bedrock,aws,vertex,google_cloud,foundry}/` plus `bedrock/mantle_client.rb`) each derive their own base URL and attach per-attempt auth, with Bedrock and Vertex also rewriting the request in `adapt_request`.
- For anything cross-SDK (environment variable and option names, header semantics, credential precedence, the non-streaming `max_tokens`/timeout guard, telemetry values, helper shapes such as the accumulated stream returning the non-streaming `Message`), matching the other SDKs is the default; mention a deliberate divergence in the PR.
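
The lazy `require` for optional integrations can be sketched as follows. The client, the `example_auth` feature, the `example-auth` gem and the message wording are all hypothetical; the real helpers word and structure this their own way:

```ruby
# frozen_string_literal: true

# Hypothetical client whose optional dependency loads on first use, not at gem load time.
class ExampleClient
  def initialize(feature: "example_auth", gem_name: "example-auth")
    require_optional(feature, gem_name)
  end

  private

  def require_optional(feature, gem_name)
    require(feature)
  rescue LoadError
    # Raising inside `rescue` keeps the original LoadError as `cause`.
    raise(LoadError, "Add the #{gem_name} gem to your Gemfile to use #{self.class.name}")
  end
end
```

Applications that never build the client never pay for the dependency, and those that do get told which gem to add.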

## Errors

- Everything the SDK raises on its own behalf derives from `Anthropic::Errors::Error` (`lib/anthropic/errors.rb`), so callers can rescue the family in one clause:
  - `APIStatusError`: the service answered with an error. It carries `url`, `status`, `headers`, `body` and the parsed `type` (the body's `error.type`), and `APIStatusError.for` picks the concrete subclass by status (`BadRequestError`, `AuthenticationError`, `PermissionDeniedError`, `NotFoundError`, `ConflictError`, `UnprocessableEntityError`, `RateLimitError`, `InternalServerError`, otherwise plain `APIStatusError`). It is raised only once the retry policy is done (408/409/429/5xx, or whatever `x-should-retry` says, are retried first). An `error` event inside an otherwise successful stream goes through the same factory using the already-open response, so `type` says more than `status` there.
  - `APIConnectionError`, with `APITimeoutError` beneath it: a transport failure with no status, which the client counts as retryable. It shares the `APIError` parent (`url`/`status`/`headers`/`body`) with `APIStatusError`.
  - `ConversionError`: raised by a typed reader whose value didn't fit the model. The message points at `Model[:field]` for the raw value, and `cause` carries the underlying error.
  - `RetryableError`: what middleware raises, or wraps anywhere in the `cause` chain, to opt a failure into the retry loop.
  - `ConfigurationError` for the credentials/config layer, and feature-specific subclasses next to their feature where a family of failures deserves its own type (`Credentials::WorkloadIdentityError`, `APIResponse::ConsumedBodyError`, the session accumulator's `AccumulationError`).
- Deliberately outside that family:
  - Bad arguments or option combinations at public entry points raise `ArgumentError`.
  - A resource a platform client can't offer raises `NotImplementedError`.
  - A missing optional gem raises a `RuntimeError`/`LoadError` naming the gem to install.
  - An exception from a tool inside the tool runner isn't an SDK failure; it becomes an `is_error: true` `tool_result` for the model.
- New code reuses these rather than adding types or raising bare `StandardError`/`RuntimeError` for SDK conditions, keeps the original exception as `cause`, and leaves HTTP-status mapping to `APIStatusError.for`.
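
A small sketch of two of these conventions: keeping the original exception as `cause`, and finding a `RetryableError` anywhere in the chain. The `Sketch` classes mirror the names above but are local stand-ins, and `parse_config`/`retryable?` are hypothetical:

```ruby
# frozen_string_literal: true

require "json"

# Local stand-ins for the error family; not the SDK's definitions.
module Sketch
  class Error < StandardError; end
  class ConfigurationError < Error; end
  class RetryableError < Error; end

  # Hypothetical: re-raises a parser failure as a family member.
  def self.parse_config(text)
    JSON.parse(text, symbolize_names: true)
  rescue JSON::ParserError
    # Raised inside `rescue`, so the JSON::ParserError becomes `cause`.
    raise(ConfigurationError, "config is not valid JSON")
  end

  # Hypothetical: walks the `cause` chain looking for a retry opt-in.
  def self.retryable?(error)
    until error.nil?
      return true if error.is_a?(RetryableError)

      error = error.cause
    end
    false
  end
end
```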

## Common mistakes

- **Rewriting or second-guessing the request.** Don't validate, hoist, merge, reorder or drop parts of a request the caller built. Transform input only as far as the API spec specifies and pass the rest through verbatim (`extra_body`/`extra_headers`/`extra_query` exist so power users can always send what they need), letting the API return an actionable 400. (Protocol translation in `adapt_request`, such as `model` into the URL or `anthropic_version`/`anthropic_beta` into the body, is mapping, not rewriting.)
- **Inferring capabilities from model IDs.** Model-name lists go stale on the next launch and rarely cover the Bedrock/Vertex spellings; use an explicit option or just send the request. (The accepted precedents are the exact-match tables mirrored from the other SDKs: `Client::MODEL_NONSTREAMING_TOKENS` and `Resources::Messages::MODELS_TO_WARN_WITH_THINKING_ENABLED`.)
- **Raising on data the SDK doesn't recognize.** Responses can carry enum values, block types and fields this version doesn't model, and the converters never raise on them. An unknown enum member comes through as the raw String; an unknown `type` inside a union of models is coerced best-effort into the nearest known variant class (whose `#type` is then that raw String, with unknown fields still reachable through `#to_h`); only wholly unmatched values stay Hashes. A class match can therefore receive unknown data, and code that cares checks `type` or the generated constants. Hand-written code should degrade the same way: handle what you recognize, pass the rest through, and keep fallback arms as no-ops unless the stream is genuinely malformed. This matters most in `MessageStream`, the tool runner and middleware, where an exception tears down the caller's response.
- **Losing wire data on the way back to the API.** When relaying API output into a new request, carry the model or a copy of its raw hash across (`to_h` is the model's live storage, so `dup` before changing it) rather than rebuilding from typed readers, which raise `ConversionError` for values that failed coercion (`model[:key]` still holds the raw value). Request bodies are symbol-keyed, so normalize a user hash's string keys once at the boundary (a stray `"model"` string key once duplicated the field on the wire). Wire names come from `Converter.dump` (`format`, not `format_`), and `Time` goes out as RFC 3339 (`iso8601`), never `to_s`.
- **Sending `nil` where the key should be omitted.** `BaseModel#to_h` and request hashes keep a key if it was ever set, so an explicitly assigned `nil` serializes as `null`, which the API treats differently from an omitted key. Build hashes without the keys you don't mean to send, and apply overrides delete-on-nil rather than with `Hash#merge`.
- **Streaming assumptions that don't hold** (each has bitten the accumulator at least once):
  - The accumulated message has to equal the non-streaming `Message`, GA and beta, so every field of `RawMessageDeltaEvent`/`MessageDeltaUsage` and their `Beta` twins gets folded, and both `resources/**/streaming_test.rb` suites test it.
  - Assigning `nil` through a generated setter poisons the field — even one declared `nil?: true` — so the next typed read raises; copy delta fields only when present.
  - An arm naming `Models::X` but not `Models::BetaX` silently no-ops on beta streams.
  - Not every block streams as text-style appends: some arrive complete at `content_block_start`, others as a placeholder plus one delta (compaction).
- **Clobbering headers.** `Util.normalized_headers` is last-wins by design (signed headers, a multipart `content-type` and a caller's `authorization` all rely on replacing), with `anthropic-beta` as the one comma-joined exception. Beta flags arrive from the `betas:` param, generator-injected per-endpoint defaults and OAuth, and all of them have to survive (in hand-written code the generated `AnthropicBeta::*` constants age better than date literals). The helper-telemetry header is likewise a set: append and de-duplicate through the existing merge helper rather than overwriting it. Header names compare case-insensitively internally, but `Net::HTTP` re-canonicalizes their casing on the wire.
- **Transport slips.** SigV4 clients sign every attempt over the exact bytes sent (materialize enumerable/multipart bodies first; `encode_content` passes an already-encoded body through) — reusing a signature across retries has shipped twice as 403s. A body containing an `IO` makes the request non-retryable on purpose (`can_retry`), since pipes can't be rewound. Streaming requests send `accept-encoding: identity`, or every event arrives in one burst at the end. Leaving `Net::HTTP#read_body` early takes `throw`/`catch`, not `break`. Middleware runs per attempt inside the retry loop, receives an immutable `APIRequest` and an `APIResponse` for every status, and opts into retries with `Errors::RetryableError`.
- **Unverified claims about the API.** Check doc comments, error messages and PR text that say "the API rejects X" or "model Y requires Z" against the official Claude API docs, not a third-party page or a bug report.
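
Key normalization and delete-on-nil overrides can be sketched together like this; `apply_overrides` and the model names are illustrative, not SDK code:

```ruby
# frozen_string_literal: true

require "json"

# Hypothetical helper: returns a new body and leaves the caller's hashes untouched.
def apply_overrides(body, overrides)
  # Symbolize once at the boundary so "model" and :model can't both end up in the body.
  overrides.transform_keys(&:to_sym).each_with_object(body.dup) do |(key, value), out|
    if value.nil?
      out.delete(key) # omit the key instead of sending null
    else
      out[key] = value
    end
  end
end

base = {model: "example-model", system: "Be concise."}

JSON.generate(base.merge(system: nil))
# => {"model":"example-model","system":null}
JSON.generate(apply_overrides(base, {"system" => nil}))
# => {"model":"example-model"}
```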
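
The streaming rules (name both twins in the arm, copy only present fields, no-op on the unrecognized) reduce to roughly this sketch. The event structs, the hash snapshot and `fold_event` are hypothetical simplifications; the real accumulator works on generated models:

```ruby
# frozen_string_literal: true

# Hypothetical stand-ins for a GA event and its unrelated beta twin.
MessageDelta = Struct.new(:fields)
BetaMessageDelta = Struct.new(:fields)

# Hypothetical fold step: returns the updated snapshot.
def fold_event(snapshot, event)
  case event
  in MessageDelta | BetaMessageDelta
    # `compact` drops nil fields so they can't overwrite values already accumulated.
    snapshot.merge(event.fields.compact)
  else
    # Unrecognized events leave the snapshot as it was instead of raising.
    snapshot
  end
end
```

Dropping `BetaMessageDelta` from the arm would raise nothing: beta events would fall into `else` and be ignored, which is why both suites need the test.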
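
The header semantics (case-insensitive names, last wins, `anthropic-beta` joined) look roughly like the sketch below. `merge_headers` is a hypothetical illustration rather than `Util.normalized_headers` itself, and it assumes String values:

```ruby
# frozen_string_literal: true

# Headers whose values accumulate instead of being replaced.
JOINED_HEADERS = ["anthropic-beta"].freeze

# Hypothetical helper; assumes every header value is a String.
def merge_headers(*sources)
  sources.each_with_object({}) do |source, merged|
    source.each do |name, value|
      key = name.to_s.downcase
      merged[key] =
        if JOINED_HEADERS.include?(key) && merged.key?(key)
          # Keep flags from every source, comma-joined.
          [merged[key], value].join(",")
        else
          value # last wins
        end
    end
  end
end
```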

## Style notes

- Type safety comes first. Downgrading a `# typed:` sigil, widening a signature to `T.anything`/`untyped`, or comparing enum values as bare strings is occasionally necessary but usually a sign to restructure: narrow by class, keep `@param`/`@return` and rbi/rbs types precise, and let the converters do coercion. `T.*` helpers are for `rbi/` only. The gem doesn't load `sorbet-runtime`, so `T.must`/`T.cast`/`T.let`/`T.unsafe` in `lib/`, `examples/` or `test/` type-check fine and then raise `NameError` when the code runs.
- Immutable things should actually be immutable: freeze constants and lookup tables, deep-freeze what you hand to user code (`Util.deep_frozen_copy`, as the middleware path does for `APIRequest`), `dup` caller-supplied arrays and hashes before storing them, and don't hand out references that let callers mutate state presented as fixed.
- Rubocop settles most formatting; the recurring manual points are:
  - double quotes unless the string contains them (`'{"a": 1}'` beats escapes, in YARD examples too)
  - parentheses on calls with arguments inside methods and blocks
  - `alias_method`, bracketed symbol arrays and `_1`/`_2` block params
  - fencing a deliberate `Type === value` with `rubocop:disable Style/CaseEquality` rather than letting autocorrect turn it into `is_a?`
- Pattern matching is the house idiom in `lib/` and `test/`, which Sorbet doesn't read; typed examples use `case … when`.
- New siblings follow the existing shape: hash-or-model reads go through `Runner#read_field`; tool serialization and API names through `Helpers::Messages.distill_input_schema_models!`/`tool_api_name`; structured-output parsing through the `unwrap` step (`parse_input_schemas!`), which any new response path has to thread through; and optional gems through a lazy `require` like the one in the Vertex client. "How do we already do this elsewhere?" is usually the first review question, and new public surface (a `BaseTool` DSL keyword, a constructor option, an env-var name) is a maintainer call rather than something to slip into a fix.
- Comments and YARD in moderation: write them for the non-obvious (an invariant, a wire-format reason, the admission rule for a lookup table), not to restate what the code does or narrate its history. Over-documenting the obvious is its own review finding. Param docs read "Defaults to `ENV["…"]`, otherwise …" and skip internal mechanics. Product names in prose follow the public docs, while identifiers, env vars and error strings never change for a rebrand.
- Documentation stays out of `README.md`: don't add any there, or links to individual docs pages or to Markdown guides in this repository. The README covers installation, a first request and the requirements, and links to the docs site once. Documentation goes on [platform.claude.com/docs](https://platform.claude.com/docs).
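
To show why a plain `freeze` isn't enough for data handed to user code, here is a minimal deep-freeze sketch. `frozen_copy` is hypothetical and only covers hashes, arrays and strings; SDK code should use `Util.deep_frozen_copy`, whose behaviour may differ:

```ruby
# frozen_string_literal: true

# Hypothetical: copies nested containers so the caller's originals stay unfrozen.
def frozen_copy(value)
  case value
  in Hash
    value.to_h { |key, item| [frozen_copy(key), frozen_copy(item)] }.freeze
  in Array
    value.map { frozen_copy(_1) }.freeze
  in String
    value.dup.freeze
  else
    value # assumption: anything else (Symbol, Integer, nil) is already immutable
  end
end
```

`freeze` on its own is shallow and applies in place, so it would both lock the caller's outer hash and leave nested arrays and strings mutable.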

## Tests

- A behaviour change comes with a test that fails before and passes after (worth saying so in the PR), covering the beta twin when the code is shared. Watch for vacuous cases: a lookup table was once mostly deleted under a "covering" test that stayed green because its inputs took a default path. Remember too that `assert_pattern { actual => ^expected }` compares, while `actual => expected` merely binds.
- `test_helper.rb` turns on `parallelize_me!` and `prove_it!`, so every test must assert something and classes run in parallel unless they `extend Minitest::Serial`. Hand-written classes touching `ENV`, WebMock or other process state do extend it, alongside `include WebMock::API` with `enable!`/`disable!` in `before_all`/`after_all` and `reset!` in `teardown`. Restore any `ENV` you change; the few `i_suck_and_my_tests_are_order_dependent!` classes are debt, not precedent.
- Retry paths don't really sleep in tests: `Kernel#sleep`/`Time.now` honour the `:mock_sleep`/`:time_now` thread variables, so set `Thread.current.thread_variable_set(:mock_sleep, [])` in `setup` when a test can retry.
- For request-shaping code, asserting on the exact wire request is what makes the test meaningful. Use WebMock's `assert_requested(…) { |req| … }` paired with a real `assert_*` (plain `webmock` is loaded, so `assert_requested` alone doesn't count towards `prove_it!`), or a capturing `request_options: {middleware: ->(req, nxt) { … }}`. For streaming, serve literal SSE bytes and check `accumulated_message`. Generated resource tests only check shapes against the mock, so behaviour tests for patches in `resources/*` go in hand-written files such as `test/anthropic/resources/messages/streaming_test.rb` and its `beta/` twin.
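
The bind-versus-compare trap is plain Ruby pattern matching, so it can be shown without Minitest; both method names here are hypothetical:

```ruby
# frozen_string_literal: true

# Hypothetical: without a pin, `expected` is rebound to `actual` and the match can't fail.
def binds_only(actual, expected)
  actual => expected
  expected
end

# Hypothetical: `^expected` checks `expected === actual` and raises on a mismatch.
def pinned_match?(actual, expected)
  actual => ^expected
  true
rescue NoMatchingPatternError
  false
end

binds_only(1, 2)    # => 1
pinned_match?(1, 2) # => false
pinned_match?(2, 2) # => true
```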
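
One possible shape for restoring `ENV` after a test, assuming the class already runs serially; `with_env` is a hypothetical helper, not part of `test_helper.rb`:

```ruby
# frozen_string_literal: true

# Hypothetical helper: applies `changes` for the block, then puts ENV back.
def with_env(changes)
  # nil records that the variable was unset beforehand.
  previous = changes.keys.to_h { [_1, ENV.fetch(_1, nil)] }
  changes.each { |name, value| ENV[name] = value }
  yield
ensure
  # Assigning nil deletes the variable; `ensure` also covers failing assertions.
  previous&.each { |name, value| ENV[name] = value }
end
```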

## Commits and pull requests

- Conventional Commits drive release-please and the changelog (`feat(scope):`, `fix(scope):`, `chore`, `docs`; `test` and `ci` are hidden). A `!` or `BREAKING CHANGE:` footer cuts a major version, which is rare and a maintainer call; describe the compatibility impact in the PR instead.
- One logical change per PR, against the current default branch, with formatting-only churn in its own commit.
- A good PR description says what was wrong (a short before/after helps), what changed, and what gives confidence: the failing-then-passing test, any manual verification, and what the sibling SDKs do when the change is visible on the wire. It also calls out behaviour changes and anything left unverified (no mock server, no cloud credentials) rather than implying it passed.
