## Contributing to documentation

The documentation for this SDK lives at [platform.claude.com/docs/en/api/sdks/ruby](https://platform.claude.com/docs/en/api/sdks/ruby). To suggest changes, open an issue.

## Setting up the environment

This repository contains a `.ruby-version` file, which should work with either [rbenv](https://github.com/rbenv/rbenv) or [asdf](https://github.com/asdf-vm/asdf) (the latter with its [Ruby plugin](https://github.com/asdf-vm/asdf-ruby)).

Please follow the instructions for your preferred version manager to install the Ruby version specified in the `.ruby-version` file.
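
To confirm that your version manager picked up the pinned version, a check along these lines may help. This is a minimal sketch: `ruby_version_matches?` is a hypothetical helper, not part of this repository, and it assumes `.ruby-version` holds a single version, optionally prefixed with `ruby-`.

```ruby
# frozen_string_literal: true

# Hypothetical helper, not part of this repository.
# Compares only the segments that are pinned, so a pin of "3.2" accepts "3.2.4",
# while a pin of "3.2.0" rejects it.
def ruby_version_matches?(path = ".ruby-version", running: RUBY_VERSION)
  # Assumption: the file holds one version, optionally prefixed with "ruby-".
  pinned = File.read(path).strip.delete_prefix("ruby-").split(".")
  !pinned.empty? && running.split(".").first(pinned.length) == pinned
end
```

From the repository root, `warn("unexpected Ruby #{RUBY_VERSION}") unless ruby_version_matches?` would flag a mismatch.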

To set up the repository, run:

```bash
$ ./scripts/bootstrap
```

This will install all the required dependencies.

## Modifying/Adding code

Most of the SDK is generated code. Manual modifications persist between generations, but they may cause merge conflicts with changes from the generator. The generator never modifies the contents of the `lib/anthropic/helpers/` and `examples/` directories.
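
One way to see which of your changes might conflict with a future generation is to filter out the two directories the generator leaves alone. In this sketch, `paths_at_risk` and the sample file names are hypothetical, and paths are assumed to be relative to the repository root.

```ruby
# frozen_string_literal: true

# Directories the generator never modifies.
GENERATOR_SAFE_PREFIXES = ["lib/anthropic/helpers/", "examples/"].freeze

# Hypothetical helper: returns the paths that fall outside the safe directories.
# Assumption: paths are relative to the repository root.
def paths_at_risk(changed_paths)
  changed_paths.reject { |path| path.start_with?(*GENERATOR_SAFE_PREFIXES) }
end

# Hypothetical file names, for illustration only.
changed = ["examples/demo.rb", "lib/anthropic/helpers/demo.rb", "lib/anthropic/demo.rb"]
puts(paths_at_risk(changed)) # prints "lib/anthropic/demo.rb"
```

In practice, the list could come from the output of `git diff --name-only`. The filter is conservative: a reported path is not necessarily generated, only outside the directories guaranteed to be untouched.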

## Adding and running examples

The generator does not modify files in the `examples/` directory, so you can freely edit them or add new ones. A new example starts from this skeleton:

```ruby
#!/usr/bin/env ruby
# frozen_string_literal: true

require_relative "../lib/anthropic"

# ...
```

```bash
$ chmod +x './examples/<your-example>.rb'

# run the example against your API
$ ruby './examples/<your-example>.rb'
```
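
Creating the file and marking it executable can also be scripted. The following is a sketch in which `scaffold_example` is a hypothetical helper, assumed to run from the repository root.

```ruby
# frozen_string_literal: true

require "fileutils"

# The header that each example file starts with.
EXAMPLE_SKELETON = <<~RUBY
  #!/usr/bin/env ruby
  # frozen_string_literal: true

  require_relative "../lib/anthropic"
RUBY

# Hypothetical helper: writes the skeleton to <dir>/<name>.rb, marks the file
# executable, and returns its path. Refuses to overwrite an existing file.
# Assumption: the default `dir` is resolved from the repository root.
def scaffold_example(name, dir: "examples")
  path = File.join(dir, "#{name}.rb")
  raise ArgumentError, "#{path} already exists" if File.exist?(path)

  File.write(path, EXAMPLE_SKELETON)
  FileUtils.chmod("+x", path)
  path
end
```

For instance, `scaffold_example("my_example")` would create `examples/my_example.rb` (a hypothetical name).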

## Using the repository from source

If you’d like to use the repository from source, you can either install it from git or reference a local clone.

To install via git in your `Gemfile`:

```ruby
gem "anthropic", git: "https://github.com/anthropics/anthropic-sdk-ruby"
```

Alternatively, clone the repository and reference the local copy in your `Gemfile`:

```bash
$ git clone -- 'https://github.com/anthropics/anthropic-sdk-ruby' '<path-to-repo>'
```

```ruby
gem "anthropic", path: "<path-to-repo>"
```
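
Because a `Gemfile` is evaluated as Ruby, both options can live in one file. This is a minimal sketch, assuming a hypothetical `ANTHROPIC_SDK_PATH` environment variable that you set yourself and the default rubygems.org source.

```ruby
# frozen_string_literal: true

source "https://rubygems.org"

# ANTHROPIC_SDK_PATH is a hypothetical variable name, not one the SDK defines.
if (local_path = ENV["ANTHROPIC_SDK_PATH"])
  # Use the local clone when the variable is set.
  gem "anthropic", path: local_path
else
  # Otherwise, install from git.
  gem "anthropic", git: "https://github.com/anthropics/anthropic-sdk-ruby"
end
```

Bundler records the chosen source in `Gemfile.lock`, so take care not to commit a lockfile that points at a local path.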

## Running commands

Running `rake` by itself will show all runnable commands.

```bash
$ bundle exec rake
```

## Running tests

Most tests require you to [set up a mock server](https://github.com/dgellow/steady) against the OpenAPI spec. Start the mock server first, then run the test suite:

```bash
$ ./scripts/mock
```

```bash
$ bundle exec rake test
```
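
When scripting both steps, tests can fail if they start before the mock server accepts connections. A sketch of one workaround is to poll its port first; `wait_for_port` and its defaults are hypothetical, and the host and port are assumed to be whatever your mock server listens on.

```ruby
# frozen_string_literal: true

require "socket"

# Hypothetical helper: returns true once host:port accepts a TCP connection,
# or false if `timeout` seconds elapse first.
def wait_for_port(host, port, timeout: 30, interval: 0.5)
  deadline = Process.clock_gettime(Process::CLOCK_MONOTONIC) + timeout

  loop do
    Socket.tcp(host, port, connect_timeout: 1).close
    return true
  rescue SystemCallError, IOError
    # Connection refused or timed out: retry until the deadline passes.
    return false if Process.clock_gettime(Process::CLOCK_MONOTONIC) >= deadline

    sleep(interval)
  end
end
```

With `port` set to the mock server's port, `wait_for_port("127.0.0.1", port) && system("bundle", "exec", "rake", "test")` runs the suite only once the server is reachable.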

## Linting and formatting

This repository uses [rubocop](https://github.com/rubocop/rubocop) to lint and format `*.rb` files, and [syntax_tree](https://github.com/ruby-syntax-tree/syntax_tree) to format both `*.rbi` and `*.rbs` files.

This library supports two separate type checkers: [sorbet](https://github.com/sorbet/sorbet) verifies `*.rbi` files, and [steep](https://github.com/soutaro/steep) verifies `*.rbs` files.
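
To illustrate how the file types relate, here is a sketch of one method with its signature in each format shown as comments. `Example::Greeter` is hypothetical, and the signature style in this repository may differ.

```ruby
# frozen_string_literal: true

# Hypothetical class, as it would appear in a *.rb file.
module Example
  class Greeter
    def greet(name, excited: false)
      excited ? "Hello, #{name}!" : "Hello, #{name}."
    end
  end
end

# Matching *.rbi declaration, verified by sorbet:
#
#   module Example
#     class Greeter
#       sig { params(name: String, excited: T::Boolean).returns(String) }
#       def greet(name, excited: false); end
#     end
#   end
#
# Matching *.rbs declaration, verified by steep:
#
#   module Example
#     class Greeter
#       def greet: (String name, ?excited: bool) -> String
#     end
#   end
```

A change to a method's parameters or return type likely needs a matching update in both signature files.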

To lint and typecheck:

```bash
$ ./scripts/lint
```

`./scripts/lint` runs the linters and type checkers from a separate bundle (`lint/Gemfile` and `lint/Gemfile.lock`) and installs its gems if they are missing. The script works on the Ruby version in the `.ruby-version` file, which is the oldest Ruby that this library supports. GitHub CI tests on the newest Ruby 3.2 release, lints on Ruby 3.4, and checks formatting on Ruby 3.4.9.

To format and fix all lint issues automatically, from the same bundle:

```bash
$ ./scripts/format
```
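
For quicker feedback on a few files, Bundler's `BUNDLE_GEMFILE` environment variable can select the lint bundle directly. This is a sketch: `lint_bundle_command` is a hypothetical helper, it assumes the lint gems are already installed, and it may omit options that `./scripts/lint` passes.

```ruby
# frozen_string_literal: true

# Hypothetical helper: builds the arguments for Kernel#system, namely an
# environment hash followed by the command and its arguments.
# Assumption: it is called from the repository root with the lint gems installed.
def lint_bundle_command(*paths, gemfile: "lint/Gemfile")
  env = {"BUNDLE_GEMFILE" => File.expand_path(gemfile)}
  [env, "bundle", "exec", "rubocop", *paths]
end
```

For example, `system(*lint_bundle_command("examples/my_example.rb"))` would lint a single (hypothetical) file. Passing the arguments separately avoids shell quoting issues in file names.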

## Editor support

### Ruby LSP

[Ruby LSP](https://github.com/Shopify/ruby-lsp) has good support for go-to-definition, but not for auto-completion.

It can be installed alongside Solargraph.

### Solargraph

[Solargraph](https://solargraph.org) has good support for auto-completion, but not for go-to-definition.

It can be installed alongside Ruby LSP.

### Sorbet

[Sorbet](https://sorbet.org) should mostly work out of the box when editing this library directly. However, keeping `*.rb` and `*.rbi` files in the same project leads to the caveats below. They should not appear when this library is used as a dependency.

1. For go-to-definition, Sorbet may not always navigate to the correct location.

2. Each generic type in `*.rbi` files produces a spurious "Duplicate type member" error.

## Documentation preview

To preview the documentation, run the following (the bracketed `PORT` argument is optional; omit the brackets when setting it):

```bash
$ bundle exec rake docs:preview [PORT=8808]
```

## License

By contributing to this repository, you agree that your contributions are licensed under the Apache License, Version 2.0 (see [LICENSE](LICENSE)).
