# Anthropic SDK for Ruby

[![Gem Version](https://img.shields.io/gem/v/anthropic.svg)](https://rubygems.org/gems/anthropic)

The Anthropic SDK for Ruby provides access to the [Claude API](https://docs.anthropic.com/en/api/) from Ruby applications.

## Documentation

Full documentation is available at **[platform.claude.com/docs/en/api/sdks/ruby](https://platform.claude.com/docs/en/api/sdks/ruby)**.

## Installation

Add the gem to your application's `Gemfile`, then run `bundle install`:

<!-- x-release-please-start-version -->

```ruby
gem "anthropic", "~> 2.25.0"
```

<!-- x-release-please-end -->
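
The `~>` operator is RubyGems' pessimistic version constraint. A minimal sketch of which releases a three-segment constraint such as `~> 2.25.0` accepts, using `Gem::Requirement`; the `allowed?` helper and the probed version numbers are hypothetical and may not correspond to real releases:

```ruby
require "rubygems"

# Hypothetical helper: true when `version` satisfies the given constraint.
def allowed?(constraint, version)
  Gem::Requirement.new(constraint).satisfied_by?(Gem::Version.new(version))
end

# Hypothetical version numbers, used only to probe the constraint.
%w[2.24.9 2.25.0 2.25.7 2.26.0].each do |version|
  puts("#{version}: #{allowed?('~> 2.25.0', version)}")
end
# 2.24.9: false
# 2.25.0: true
# 2.25.7: true
# 2.26.0: false
```

In other words, `~> 2.25.0` means `>= 2.25.0` and `< 2.26.0`: Bundler may pick up patch releases, but moving to a new minor version requires editing the constraint.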

## Getting started

Set the `ANTHROPIC_API_KEY` environment variable, then create a client and send a message:

```ruby
require "bundler/setup"
require "anthropic"

anthropic = Anthropic::Client.new(
  api_key: ENV["ANTHROPIC_API_KEY"] # This is the default and can be omitted
)

# Send a single user message, capping the reply at 1024 tokens
message = anthropic.messages.create(
  max_tokens: 1024,
  messages: [{role: "user", content: "Hello, Claude"}],
  model: Anthropic::Model::CLAUDE_OPUS_5_6
)

# Print the content of Claude's reply
puts(message.content)
```
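
To work with the reply as a plain string, you may want to collect only its text. A minimal sketch, assuming `message.content` is an array of blocks that respond to `type` and that text blocks respond to `text`; `ContentBlock`, `text_of`, and the sample values are hypothetical stand-ins so the example runs without an API call:

```ruby
# Hypothetical stand-in for the blocks in `message.content`
# (assumption: each block has a `type`, and text blocks have `text`).
ContentBlock = Struct.new(:type, :text, keyword_init: true)

# Hypothetical helper: joins the text blocks and skips every other block type.
# `to_s` lets the comparison work whether `type` is a Symbol or a String.
def text_of(content)
  content.select { |block| block.type.to_s == "text" }.map(&:text).join
end

# Placeholder data, not a real API response.
content = [
  ContentBlock.new(type: :text, text: "first part, "),
  ContentBlock.new(type: :other, text: nil),
  ContentBlock.new(type: :text, text: "second part")
]

puts(text_of(content)) # prints "first part, second part"
```

Under the same assumption, `puts(text_of(message.content))` would print only the text of a real reply.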

## Requirements

Ruby 3.2.0 or later.
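
A minimal sketch for checking the running interpreter against this minimum; `MINIMUM_RUBY` and `supported_ruby?` are hypothetical names, not part of the SDK:

```ruby
require "rubygems"

# Hypothetical constant holding the minimum version listed in this section.
MINIMUM_RUBY = Gem::Version.new("3.2.0")

# Hypothetical helper: compares versions segment by segment.
def supported_ruby?(version = RUBY_VERSION)
  Gem::Version.new(version) >= MINIMUM_RUBY
end

# Print a warning to stderr when the current interpreter is too old.
warn("Ruby #{RUBY_VERSION} is older than #{MINIMUM_RUBY}") unless supported_ruby?
```

`Gem::Version` is used instead of plain string comparison because strings sort character by character, which would place `"3.10.0"` before `"3.2.0"`.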

## Contributing

See [CONTRIBUTING.md](./CONTRIBUTING.md).

## License

This project is licensed under the Apache License, Version 2.0. See the [LICENSE](LICENSE) file for details. Versions released before the change from the MIT License, and third-party contributions merged before it, remain under the MIT License. See [LICENSE-MIT](LICENSE-MIT).

## Acknowledgements

Thank you to [@alexrudall](https://github.com/alexrudall) for giving feedback, donating the `anthropic` Ruby gem name, and paving the way by building the first Anthropic Ruby SDK.
