# Review instructions

## Report these as Important, in addition to functional bugs

- A violation of this repository's `CLAUDE.md`. Quote the rule it breaks
- A new public name, parameter or option that the PR description does not list
- A new hand-written public name, parameter or option with a word in the wrong
  case, unless it overrides or implements an existing one, or matches the same
  option on another client. In PascalCase and camelCase:
  - An initialism must be in capitals (`APIKey`, `UserID`), unless it starts a
    camelCase name (`apiKey`)
  - A product name that isn't an initialism must keep its capitals (`GitLab`)
- A behavior change that still applies with the PR's feature switched off
- A client-side copy of validation that the API already performs
- A new runtime check that the code could go on without: either a check of an
  API response, including a model's tool input, or a type check of input the
  caller's types cover, even in a language that doesn't enforce them. A clearer
  error for a value that would fail anyway isn't a reason to add one, and
  neither is being more idiomatic or more robust. This rule doesn't cover:
  - A null check on an optional value
  - A check of a value that decides a security or permission question
  - A tool runner parsing a model's tool input into the tool's declared type
  - A check before reading into an error body that may not be an object, where
    that read would otherwise throw. The fields it reads still pass through
    as-is
- Code that validates, reorders, defaults or drops part of a request the caller
  built
- Code that fails on an enum member, union variant or field this version does
  not know
- A fix made to only one copy of logic that exists more than once
- A behavior change with no test that fails before it and passes after
- A hand-written list of fields, variants or names that generated code also
  carries, where a missed member would cause a bug, with no tripwire test
- A comment that restates the code, or that runs past three lines on a symbol
  that is not public
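
The tripwire rule above can be sketched as follows, reading "tripwire test" as a
test that fails when generated code gains a member the hand-written list lacks.
Every name here (`Generated::JobState`, `JobStates`, `unclassified_states`) is
hypothetical and not taken from this repository.

```ruby
# Hypothetical stand-in for generated code.
module Generated
  module JobState
    QUEUED = :queued
    RUNNING = :running
    SUCCEEDED = :succeeded
    FAILED = :failed

    def self.values
      constants.map { |name| const_get(name) }
    end
  end
end

# Hypothetical hand-written lists that mirror the generated members.
module JobStates
  PENDING = %i[queued running].freeze
  FINISHED = %i[succeeded failed].freeze

  # An unknown state returns false instead of raising, so a missed
  # finished state would keep a polling loop running.
  def self.finished?(state)
    FINISHED.include?(state)
  end
end

# Generated members that neither hand-written list covers.
def unclassified_states(generated = Generated::JobState.values)
  generated - JobStates::PENDING - JobStates::FINISHED
end

# The tripwire: this belongs in the test suite, not in runtime code.
missing = unclassified_states
raise "classify these job states: #{missing.inspect}" unless missing.empty?
```

The failure happens in the test suite when the code is regenerated, while the
runtime path still accepts members it does not know.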

## Don't report these

- A missing runtime check of an API response, a missing runtime type check of
  input the caller's types cover, or missing client-side validation. Don't
  suggest one as an idiom or for robustness. The exceptions are:
  - A value that decides a security or permission question
  - Reading into an error body that may not be an object, where that read would
    otherwise throw. The fields it reads still pass through as-is
- What an application can do to its own process, credentials or telemetry
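
A minimal sketch of the error-body exception, assuming the body is already
decoded from JSON and may carry a `"message"` field. The method name
`error_message` and that field are hypothetical.

```ruby
# Hypothetical helper: reads one field from a decoded error body.
def error_message(body)
  # Needed: indexing nil or an Array with a String key raises.
  return nil unless body.is_a?(Hash)

  # No check on the field itself; its value is returned as-is.
  body["message"]
end

error_message({ "message" => "overloaded" }) # => "overloaded"
error_message({ "message" => 42 })           # => 42
error_message(["not", "an", "object"])       # => nil
```

The check covers only the read that would throw. A second check that
`"message"` is a String would fall outside the exception.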

## This repository's own rules

The generator writes everything in this file outside this section. Rules for
reviewing this repository's hand-written code go here, and a change anywhere
else in the file belongs in the generator.

### Report these as Important, in addition to functional bugs

- A `case … in` on an event, content block or other API value with no `else` or
  catch-all arm that lets the value through, because an unmatched value raises
  `NoMatchingPatternError`
- Request rewriting, signing or response decoding that is specific to one
  platform and does not run from that client's `provider_middleware`
- A middleware, or a middleware API for users, built from separate request and
  response hooks. A middleware is an object with `#call(req, nxt)`
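
The `case … in` and middleware rules above can be sketched together.
`trim_text`, `PlatformMiddleware` and the `x-platform` header are hypothetical.

```ruby
require "anthropic"

# Hypothetical: handles one known block type and returns any other unchanged.
def trim_text(block)
  case block.type
  in :text
    block.text.strip
  else
    block # without this arm, an unknown type raises NoMatchingPatternError
  end
end

# Hypothetical middleware: one #call covers both the request and the response.
class PlatformMiddleware
  def call(req, nxt)
    headers = {**req.headers, "x-platform" => "example"}
    nxt.call(req.with(headers: headers))
  end
end

client = Anthropic::Client.new(middleware: PlatformMiddleware.new)
```

Because one method wraps the call to `nxt`, state from the request side stays in
a local variable for the response side, with nothing to pass between hooks.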

### Don't report these

- `String#downcase` on a header name as locale-sensitive. It does not consult
  the process locale
- A `Data.define` or `Struct.new` type that `private_constant` or an `Internal`
  namespace hides from users
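
A small sketch of code that uses both patterns and would not be reported under
these rules. `ExampleClient`, `Header` and `normalize` are hypothetical names.

```ruby
# Hypothetical module, not part of this repository.
module ExampleClient
  Header = Struct.new(:name, :value)
  private_constant :Header # ExampleClient::Header raises NameError for users

  # downcase ignores the process locale; Turkic rules need downcase(:turkic).
  def self.normalize(headers)
    headers.map { |name, value| Header.new(name.downcase, value).to_a }.to_h
  end
end

ExampleClient.normalize({ "X-Request-ID" => "1" }) # => {"x-request-id"=>"1"}
```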
