# Message Helpers

## Streaming Responses

```ruby
require "anthropic"

anthropic = Anthropic::Client.new

stream = anthropic.messages.stream(
  max_tokens: 1024,
  messages: [{role: :user, content: "Say hello there!"}],
  model: :"claude-sonnet-5-6"
)

stream.text.each do |text|
  print(text)
end
puts
```

`client.messages.stream` returns a `MessageStream` which is an `Enumerable` that emits events and accumulates messages.

The HTTP stream will be cancelled when the MessageStream's events are exhausted, or if you call break while consuming the stream. You can also close it prematurely by calling `stream.close`.

See examples of streaming helpers in action in:

- [`examples/messages_stream.rb`](examples/messages_stream.rb) - Basic streaming
- [`examples/messages_stream_advanced.rb`](examples/messages_stream_advanced.rb) - Advanced streaming patterns
- [`examples/thinking_stream.rb`](examples/thinking_stream.rb) - Thinking events streaming
- [`examples/tools_stream.rb`](examples/tools_stream.rb) - Tool use streaming
- [`examples/citations_stream.rb`](examples/citations_stream.rb) - Document citations streaming
- [`examples/text_stream.rb`](examples/text_stream.rb) - Text streaming
- [`examples/web_search_stream.rb`](examples/web_search_stream.rb) - Web search streaming

### Methods

#### `.text`

Iterate over just the text deltas in the stream:

```ruby
stream.text.each do |text|
  print(text)
end
puts
```

#### `.close`

Aborts the request.
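
A minimal sketch of stopping a stream early. The helper name `read_text_up_to` is hypothetical.

```ruby
# Hypothetical helper: returns at most `limit` characters of streamed text.
def read_text_up_to(stream, limit)
  buffer = +""
  stream.text.each do |text|
    buffer << text
    break if buffer.length >= limit # stop reading once we have enough
  end
  buffer[0, limit]
end
```

Calling `break` while consuming the stream cancels the HTTP stream.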

#### `.until_done`

Blocks until the stream has been read to completion.

#### `.accumulated_message`

Blocks until the stream has been read to completion and returns the accumulated `Message` object.

#### `.accumulated_text`

Blocks until the stream has been read to completion and returns all `text` content blocks concatenated together.

#### `.headers`

Returns the HTTP response headers from the streaming request. Provides access to rate limit information, request IDs, and other metadata.

#### `.request_id` / `.workspace_id`

Returns the `request-id` / `anthropic-workspace-id` response header from the streaming request, or `nil` if absent.

#### `.status`

Returns the HTTP status code from the streaming request.
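
As a sketch of how these methods combine, the hypothetical `stream_summary` helper reads a stream to the end and gathers the text with the response metadata, for example for logging.

```ruby
# Hypothetical helper: builds a loggable hash from a MessageStream.
def stream_summary(stream)
  {
    text: stream.accumulated_text, # blocks until the stream is complete
    status: stream.status,
    request_id: stream.request_id,
    workspace_id: stream.workspace_id
  }.compact # drops headers that were absent (nil)
end
```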

### Events

The events listed here are only the event types that the SDK extends. For a full list of the events returned by the API, see [these docs](https://platform.claude.com/docs/en/api/messages-streaming#event-types).

```ruby
require "anthropic"

anthropic = Anthropic::Client.new

stream = anthropic.messages.stream(
  max_tokens: 1024,
  messages: [{role: :user, content: "Say hello there!"}],
  model: :"claude-sonnet-5-6"
)

stream.each do |event|
  case event
  when Anthropic::Streaming::TextEvent
    print(event.text)
  when Anthropic::Streaming::ContentBlockStopEvent
    print("\n\ncontent block finished accumulating #{event.content_block}")
  end
end

puts

# you can still get the final accumulated message after the loop,
# as long as the entire stream was consumed inside of it
accumulated = stream.accumulated_message
puts("accumulated message: #{accumulated.to_json}")
```

#### `TextEvent`

This event is yielded whenever the API returns a text `content_block_delta` event. It includes the delta and the accumulated snapshot, e.g.

```ruby
when Anthropic::Streaming::TextEvent
  event.text  # " there"
  event.snapshot  # "Hello, there"
```

#### `InputJsonEvent`

This event is yielded whenever the API returns a JSON `content_block_delta` event. It includes the delta and the accumulated snapshot, e.g.

```ruby
when Anthropic::Streaming::InputJsonEvent
  event.partial_json  # ' there"'
  event.snapshot  # '{"message": "Hello, there"'
```

#### `MessageStopEvent`

This event is yielded when a full `Message` object has been accumulated.

```ruby
when Anthropic::Streaming::MessageStopEvent
  event.message  # Message
```

#### `ContentBlockStopEvent`

This event is yielded when a full `ContentBlock` object has been accumulated.

```ruby
when Anthropic::Streaming::ContentBlockStopEvent
  event.content_block  # ContentBlock
```

With `resumption` enabled and the `resumption-2026-10-08` beta, a response can stop in the middle of a block. In `client.beta.messages.stream`:

- `event.incomplete` is `true` for the block that was cut off, and `event.content_block` is an `incomplete_*` block, such as `incomplete_tool_use`. `stream.accumulated_message` has it in `incomplete_content`, not `content`.
- When you resume the turn, the response repeats the output of that block. Events for the repeated output have `replayed` set to `true`, and `stream.text` skips them.
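
If you read events yourself rather than using `stream.text`, you need to skip replayed output on your own. A minimal sketch, assuming the SDK is loaded; the helper name `collect_new_output` is hypothetical.

```ruby
# Hypothetical helper: returns the new text and the block that was cut off, if any.
def collect_new_output(stream)
  text = +""
  cut_off = nil

  stream.each do |event|
    case event
    when Anthropic::Streaming::TextEvent
      # Events for the repeated output have `replayed` set to `true`.
      text << event.text unless event.replayed == true
    when Anthropic::Streaming::ContentBlockStopEvent
      cut_off = event.content_block if event.incomplete
    end
  end

  {text: text, cut_off: cut_off}
end
```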

#### `CitationEvent`

```ruby
when Anthropic::Streaming::ContentBlockStopEvent
    event.citation # Citation
    event.snapshot # Array[Citation] including all of the accumulated citations so far
```

#### `ThinkingEvent`

```ruby
when Anthropic::Streaming::ThinkingEvent
  event.thinking # String
  event.snapshot # The accumulated thinking so far
```

#### `SignatureEvent`

```ruby
when Anthropic::Streaming::SignatureEvent
  event.signature # Signature from a signature_delta event
```
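
The fragments above are branches of a single `case` statement. A minimal sketch that puts several of them together, assuming the SDK is loaded; the helper name `split_stream` and the result keys are hypothetical.

```ruby
# Hypothetical helper: sorts streamed output by event type.
def split_stream(stream)
  result = {text: +"", thinking: +"", citations: [], signatures: []}

  stream.each do |event|
    case event
    when Anthropic::Streaming::TextEvent
      result[:text] << event.text
    when Anthropic::Streaming::ThinkingEvent
      result[:thinking] << event.thinking
    when Anthropic::Streaming::CitationEvent
      result[:citations] << event.citation
    when Anthropic::Streaming::SignatureEvent
      result[:signatures] << event.signature
    end
    # Any other event type falls through and is ignored.
  end

  result
end
```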

# Input Schema Helpers

Input schemas define structured data classes for tools and structured outputs using `Anthropic::BaseModel`.

## Basic Usage

```ruby
class GetWeatherInput < Anthropic::BaseModel
  required :location, String, doc: "The city and state, e.g. San Francisco, CA"
  optional :unit, Anthropic::EnumOf[:celsius, :fahrenheit], doc: "Temperature unit"
end

class GetWeather < Anthropic::BaseTool
  doc "Get the current weather in a given location"
  input_schema GetWeatherInput

  def call(input) = ...
end
```

## Field Types

- `required :name, Type` - Required field
- `optional :name, Type, doc: "description"` - Optional field
- `required :name, Type, doc: "description", nil?: true` - Required but nullable

## Supported Types

### Basic Types

**`String`** - Text values with optional validation:

```ruby
required :name, String, doc: "User's full name"
required :code, String, min_length: 3, doc: "Airport code (e.g., JFK)"
```

**`Integer`** - Whole numbers:

```ruby
required :age, Integer, doc: "Age in years"
optional :max_stops, Integer, nil?: true
```

**`Float`** - Decimal numbers:

```ruby
required :price, Float, doc: "Price in USD"
required :latitude, Float, doc: "GPS latitude"
```

**`Anthropic::Boolean`** - true/false values:

```ruby
optional :flexible_dates, Anthropic::Boolean
optional :nonstop_only, Anthropic::Boolean, nil?: true
```

### Complex Types

**`Anthropic::EnumOf[:option1, :option2]`** - Limited set of values:

```ruby
required :cabin, Anthropic::EnumOf[:economy, :premium, :business, :first]
required :unit, Anthropic::EnumOf[:celsius, :fahrenheit], nil?: true
```

**`Anthropic::ArrayOf[Type]`** - Arrays of any supported type:

```ruby
required :passengers, Anthropic::ArrayOf[Passenger, nil?: true]
optional :preferred_airlines, Anthropic::ArrayOf[String], nil?: true
required :coordinates, Anthropic::ArrayOf[Float]
```

**`Anthropic::UnionOf[Type1, Type2]`** - Multiple possible types:

```ruby
required :origin, Anthropic::UnionOf[String, Airport]  # Either "JFK" or Airport object
required :value, Anthropic::UnionOf[Integer, String]   # Either 42 or "42"
```

**Nested Models** - Other `Anthropic::BaseModel` subclasses:

```ruby
class Airport < Anthropic::BaseModel
  required :code, String
  required :name, String
end

class FlightSearch < Anthropic::BaseModel
  required :origin, Airport           # Nested object
  optional :alternate, Airport, nil?: true
end
```

### Nullable Fields with `nil?: true`

Add `nil?: true` to make any field accept `nil` values:

```ruby
class Passenger < Anthropic::BaseModel
  required :name, String                                          # Cannot be nil
  required :seat, Anthropic::EnumOf[:window, :aisle], nil?: true  # Can be nil
  optional :bags, Integer, nil?: true                             # Optional AND nullable
end
```

This also works for the elements of `ArrayOf[...]` and `HashOf[...]`:

```ruby
Anthropic::ArrayOf[String, nil?: true]
```

You can also use `Anthropic::UnionOf[..., NilClass]` to construct an arbitrary nilable type:

```ruby
Anthropic::UnionOf[String, NilClass]
```

**Usage patterns:**

- `required :field, Type` - Must be provided, cannot be nil
- `required :field, Type, nil?: true` - Must be provided, but can be nil
- `optional :field, Type` - May be omitted, cannot be nil if provided
- `optional :field, Type, nil?: true` - May be omitted or be nil
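
The four patterns combine two independent checks: whether the key is present, and whether its value is `nil`. A plain Ruby sketch of that rule, which is an illustration and not the SDK's validation code; `field_accepted?` and its keywords are hypothetical.

```ruby
# Hypothetical helper: checks presence and nil-ness only, not the value's type.
def field_accepted?(input, name, required:, nilable:)
  # A missing key is only acceptable for optional fields.
  return !required unless input.key?(name)

  # A present key may hold nil only when the field is nilable.
  nilable || !input[name].nil?
end

field_accepted?({seat: nil}, :seat, required: true, nilable: true)   # => true
field_accepted?({}, :seat, required: true, nilable: true)            # => false
field_accepted?({}, :bags, required: false, nilable: false)          # => true
field_accepted?({bags: nil}, :bags, required: false, nilable: false) # => false
```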

# Tool Use Helpers

Tools let Claude call external functions. There are three approaches:

## 1. Manual Tool Handling

Handle tool calls yourself:

```ruby
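client = Anthropic::Client.new
user_message = {role: :user, content: "What's the weather in San Francisco, CA?"} # example prompt

message = client.messages.create(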
  model: "claude-sonnet-5-6",
  max_tokens: 1024,
  messages: [user_message],
  tools: [GetWeather.new]
)

if message.stop_reason == :tool_use
  tool = message.content.grep(Anthropic::Models::ToolUseBlock).first
  # Execute your tool logic here
  # Then send a tool_result back to continue the conversation
end
```
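
A minimal sketch of the full manual loop for a single tool, assuming the SDK is loaded and that `parsed` on each `tool_use` block holds the input model that `#call` expects. The helper name `converse_with_tool` and the `max_turns` limit are hypothetical.

```ruby
# Hypothetical helper: runs tool calls until Claude stops asking for them.
def converse_with_tool(client, tool, messages, model:, max_turns: 10)
  history = messages.dup

  max_turns.times do
    message = client.messages.create(model: model, max_tokens: 1024, messages: history, tools: [tool])
    return message unless message.stop_reason == :tool_use

    # One tool_result per tool_use block, matched by id.
    results = message.content.grep(Anthropic::Models::ToolUseBlock).map do |tool_use|
      # Assumption: `parsed` is the input model instance for this tool.
      output = tool.call(tool_use.parsed)
      {type: :tool_result, tool_use_id: tool_use.id, content: output.to_s}
    end

    # The assistant turn goes back unchanged, followed by the results as a user turn.
    history += [{role: :assistant, content: message.content}, {role: :user, content: results}]
  end

  raise "still calling tools after #{max_turns} turns"
end
```

With more than one tool, look up the tool to run by the block's `name`.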

## 2. Streaming Tools

Get tool input as it streams:

```ruby
stream = client.messages.stream(
  model: "claude-sonnet-5-6",
  max_tokens: 1024,
  tools: [GetWeather.new],
  messages: [...]
)

stream.each do |event|
  case event
  in Anthropic::Streaming::InputJsonEvent
    puts(event.partial_json) # Incremental JSON
    puts(event.snapshot)     # Full JSON so far
  else
    # ignore other events; without `else`, `case/in` raises NoMatchingPatternError
  end
end

# Get parsed tool calls
tool_uses = stream.accumulated_message.content.grep(Anthropic::ToolUseBlock)
```

## 3. Auto-Looping Tool Runner (Beta)

Automatically execute tools and continue the conversation:

```ruby
class CalculatorInput < Anthropic::BaseModel
  required :lhs, Float
  required :rhs, Float
  required :operator, Anthropic::InputSchema::EnumOf[:+, :-, :*, :/]
end

class Calculator < Anthropic::BaseTool
  doc "i am a calculator and i am good at math"

  # you must specify the input schema to the tool
  input_schema CalculatorInput

  # you can override `#parse` to pre-process the tool call arguments prior to `#call`
  def parse(value) = value

  def call(expr)
    expr.lhs.public_send(expr.operator, expr.rhs)
  end
end

tool = Calculator.new

# Automatically handles the tool execution loop
client.beta.messages.tool_runner(
  model: "claude-sonnet-5-6",
  max_tokens: 1024,
  messages: [{role: "user", content: "What's 15 * 7?"}],
  tools: [tool]
).each_message { puts _1.content }
```

### Message Threads in the Tool Runner

The tool runner keeps its conversation in a [message thread](#message-threads-beta) by default. Pass `thread: false` to send the whole history with every request. `system_` and `tools` cannot change during a run unless you pass `thread: false`.

### Tool Runner Methods

#### `#each_message` - Process Messages as They Complete

Process each message after Claude responds. Good for filtering content or triggering actions:

```ruby
runner.each_message do |message|
  text_blocks = message.content.grep(Anthropic::Models::Beta::BetaTextBlock)
  puts "Claude says: #{text_blocks.first&.text}" unless text_blocks.empty?
end
```

#### `#each_streaming` - Get Real-Time Streaming Updates

See text and tool calls as they stream in:

```ruby
runner.each_streaming do |stream|
  stream.each { |event| print(event.text) if event.respond_to?(:text) }
  puts "\nFinal: #{stream.accumulated_text}"
end
```

#### `#next_message` - Manual Step-by-Step Control

Get one message at a time for fine-grained control:

```ruby
loop do
  message = runner.next_message
  break if message.nil?
  # Process message and decide whether to continue
end
```

#### `#feed_messages` - Inject Messages Mid-Conversation

Add your own messages to guide the conversation:

```ruby
runner.each_message do |message|
  if message.content.grep(Anthropic::Models::Beta::BetaTextBlock).any? { |block| block.text.include?("let me") }
    runner.feed_messages({role: :user, content: "Say 'allow me' instead"}, ...)
  end
end
```

#### `#params` - Inspect and Modify Request Parameters

Returns the runner's current parameters. Inspect `#params` to see the request parameters that produced the current response.

`runner.params[:messages]` holds the conversation so far, tool calls and results included. The runner copies the `messages` array you create it with or assign with `runner.params = …`, so your own array stays as it was.

Modify `#params` to customize the parameters of the next request:

```ruby
runner.each_message do |message|
  puts runner.params

  runner.params.update(max_tokens: 9999)
end
```

#### `#add_tools` / `#remove_tools` - Add and Remove Tools Mid-Conversation

Changing `tools:` in the middle of a conversation misses the prompt cache for everything sent so far. With the `inline-tools-2026-09-15` beta, a tool change is sent as a message instead, and `#add_tools` and `#remove_tools` do that for you. `tools:` stays exactly as you first passed it.

```ruby
runner = client.beta.messages.tool_runner(
  model: "claude-sonnet-5-6",
  max_tokens: 1024,
  betas: ["inline-tools-2026-09-15"],
  messages: [{role: "user", content: "Find a slot for a 30 minute call with Sam next week."}],
  tools: [GetTime.new]
)

find_free_slots = FindFreeSlots.new
runner.each_message do |message|
  runner.add_tools(find_free_slots) if calendar.just_connected?
  runner.remove_tools(find_free_slots) if calendar.just_disconnected? # or by name: "find_free_slots"
end
```

`#add_tools` takes one or more tools in any form that `tools:` accepts, and always sends the whole definition.

- An `Anthropic::BaseTool` can be called from the request that carries its definition, and replaces a tool of the same name straight away: a call the model has already made in the message you're handling runs the new one.
- A raw definition is sent as given and never run by the tool runner. That covers server tools such as `{type: "web_search_20250305", name: "web_search"}` and client tools with nothing to run behind them (a call to one gets the "not found" error result). It also stops a tool of the same name from running.
- An `mcp_toolset` definition also needs its server in `mcp_servers:`, which `#add_tools` doesn't change.

`#remove_tools` takes one or more tools, or their names. A removed tool stops being run straight away, so a call the model has already made to it in the message you're handling gets the "not found" error result. It stays removed until you pass it to `#add_tools` again. Removing a server tool only tells the model.

A few things to know:

- Changes made while you're handling a message go out together as one `role: :system` message right after that turn's tool results, in the order you made them. Changes made before the first request follow the initial messages.
- After a paused turn (`pause_turn`) the turn is sent back as it came, and the changes go out with the request after that.
- Changes still waiting when the run ends are never sent, even when `#compact_before_next_turn` compacts after that last turn.
- A change made on the same turn as `#compact_before_next_turn` goes out with the compaction request, and the tools you added or removed stay that way for the tool runner after the compaction.
- In the rare case where a compaction response comes back without `tool_changes` even though the summarized messages added or removed tools, the model goes back to the tools in `tools:` and the tool runner does not detect it. Call `#add_tools` / `#remove_tools` again after that compaction if you need the change restored.
- The runner doesn't add the beta for you, so pass `betas: ["inline-tools-2026-09-15"]`.
- Changing `tools:` through `#params` still works with `thread: false`, but misses the prompt cache. On a [message thread](#message-threads-in-the-tool-runner) the runner raises `Anthropic::Errors::Error`.
- Use either these methods or `tool_addition` / `tool_removal` blocks you append yourself for a given tool, not both.

#### `#run_until_finished` - Complete and Get All Messages

Let the conversation finish, then process all messages at once:

```ruby
first_msg = runner.next_message
runner.feed_messages({role: :user, content: "Be more confident"}) if needed
all_messages = runner.run_until_finished
```

#### `#compact_before_next_turn` - Compact the Conversation

With the `compact-2026-09-04` beta, you decide when a conversation is compacted: a request with the `compaction` param returns a single `compaction` block, which then replaces the messages it summarizes. In a tool runner, call `#compact_before_next_turn` and the runner does this for you:

```ruby
runner = client.beta.messages.tool_runner(
  model: "claude-sonnet-5-6",
  max_tokens: 1024,
  betas: ["compact-2026-09-04"],
  messages: [{role: "user", content: "Find every page that mentions rate limits."}],
  tools: [search_docs]
)

runner.each_message do |message|
  runner.compact_before_next_turn if message.usage.input_tokens > 100_000
end
```

The call only schedules the compaction. Once the current turn has finished, including any tool calls, the runner requests a summary, replaces its messages with the compaction response the API returns, and carries on. A turn that was paused (`pause_turn`) is resumed and finished first. If the current turn is the last one, the runner compacts and then stops. If you call it before the first request, the compaction is the first request, unless a turn is paused.

You get the compaction response like any other message (`#each_message` and `#each_streaming` yield it, `#next_message` returns it), and it doesn't count towards `max_iterations`. It has `stop_reason: :compaction`, the summary is in `message.content.first.content`, and its top-level `usage.input_tokens` and `usage.output_tokens` are 0: what the compaction cost is in `usage.iterations`. Calling `#compact_before_next_turn` while handling that message does nothing, so a threshold like the one above doesn't compact twice.
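
A minimal sketch of telling compaction responses apart from regular messages and recording each summary with its cost. The helper name `run_with_compaction` and the `threshold` keyword are hypothetical.

```ruby
# Hypothetical helper: runs to completion and returns one record per compaction.
def run_with_compaction(runner, threshold:)
  compactions = []

  runner.each_message do |message|
    if message.stop_reason == :compaction
      # Top-level token counts are 0 here, so keep `usage.iterations` for the cost.
      compactions << {summary: message.content.first.content, iterations: message.usage.iterations}
    elsif message.usage.input_tokens > threshold
      runner.compact_before_next_turn # only schedules the compaction
    end
  end

  compactions
end
```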

`#compact_before_next_turn` takes the same config as the `compaction:` param of `messages.create`, for example to give your own summarization instructions:

```ruby
runner.compact_before_next_turn({type: :summarize, instructions: "Keep the page URLs found so far."})
```

A few things to know:

- Calling it again before the compaction runs replaces the pending one.
- The runner doesn't add the beta for you, so pass `betas: ["compact-2026-09-04"]`.
- `context_management`, `stop_sequences`, a `tool_choice` that forces a tool (`any` or `tool`) and the output format (`output_config[:format]`, also in each entry of `fallbacks`, or the deprecated `output_format`) are left out of the compaction request, because the API doesn't accept them together with `compaction`, and are sent again afterwards. `#compact_before_next_turn` raises an `ArgumentError` if `context_management` has a `compact_*` edit, and so does adding one while a compaction is pending.
- While you're handling the compaction response in an `#each_message` or `#each_streaming` block, `#feed_messages` and assigning `runner.params = …` with different `messages` raise an `ArgumentError`, because the compaction response is about to replace the messages. Other params can still be changed. To change the messages in a way the runner notices during a run, assign `runner.params = …` or use `#feed_messages`; editing the array in place is not detected while a compaction is in progress.
- If the API returns no summary, the runner prints a warning and keeps the messages as they are.
- If the run ends on a turn that was cut short with tool calls that never ran (`stop_reason: :max_tokens`, for example), the pending compaction is skipped with a warning. With the resumption beta, the same goes for a turn whose last complete block is thinking or a server tool's call or result, unless you appended a message to the thread after it. It is also skipped if the run stops at `max_iterations` or you `break` out of the block.
- By the time `#next_message` returns the last message, the run has already finished. To compact after it, call `#compact_before_next_turn` and then `#next_message` once more.
- The `compaction` param itself can't be set on a tool runner, because every request in the loop would compact again.
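
Compacting after the last message with `#next_message` can be sketched as follows. It assumes that `stop_reason: :end_turn` marks the last message of the run; the helper name `finish_then_compact` is hypothetical.

```ruby
# Hypothetical helper: steps to the last message, then compacts once.
# Returns nil if the run ends without an :end_turn message.
def finish_then_compact(runner)
  loop do
    message = runner.next_message
    return nil if message.nil?
    # Assumption: :end_turn means the run has finished.
    break if message.stop_reason == :end_turn
  end

  runner.compact_before_next_turn
  runner.next_message # expected to be the compaction response
end
```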

## Tool Definition Options

`doc` and `input_schema` declare a tool's `description` and `input_schema`, and its `name` is derived from the class name. Every other property of the [tool definition](https://platform.claude.com/docs/en/agents-and-tools/tool-use/implement-tool-use) (such as `strict`, `cache_control`, `defer_loading`, `allowed_callers`, `eager_input_streaming` or `input_examples`) is declared with `tool_options`. The options are sent whenever the tool is passed in `tools:`, whether to `create`, `stream` or the tool runner:

```ruby
class Calculator < Anthropic::BaseTool
  doc "i am a calculator and i am good at math"
  input_schema CalculatorInput

  # guarantee schema-conformant tool calls, and put a prompt-caching breakpoint after this tool
  tool_options strict: true, cache_control: {type: :ephemeral}

  def call(expr)
    expr.lhs.public_send(expr.operator, expr.rhs)
  end
end
```

Options accumulate: calling `tool_options` again merges into what was already declared, and a subclass starts from its superclass's options. Shared settings can therefore live on a common base class:

```ruby
class StrictTool < Anthropic::BaseTool
  tool_options strict: true
end

class Calculator < StrictTool
  doc "i am a calculator and i am good at math"
  input_schema CalculatorInput
  tool_options cache_control: {type: :ephemeral} # sent with strict: true as well
  # ...
end
```
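
A plain Ruby sketch of that accumulation rule, not the SDK's implementation. The `*Sketch` classes are hypothetical.

```ruby
# Hypothetical stand-in for a tool base class with accumulating options.
class ToolSketch
  class << self
    # Merges new options into the existing ones and returns the result.
    def tool_options(**options)
      @tool_options = (@tool_options || {}).merge(options)
    end

    # Seeds each subclass with a copy of its superclass's options.
    def inherited(subclass)
      super
      subclass.tool_options(**tool_options)
    end
  end
end

class StrictSketch < ToolSketch
  tool_options strict: true
end

class CalculatorSketch < StrictSketch
  tool_options cache_control: {type: :ephemeral}
end

CalculatorSketch.tool_options.keys # => [:strict, :cache_control]
StrictSketch.tool_options.keys     # => [:strict]
```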

See [strict tool use](https://platform.claude.com/docs/en/agents-and-tools/tool-use/strict-tool-use) for what `strict: true` guarantees and the schema features it supports.

## Tools Added Mid-Conversation

With the `inline-tools-2026-09-15` beta, a `tool_addition` block in a `role: :system` message can define a tool by value. Its `definition` takes the same forms as an entry of `tools:`: it is sent as the same tool definition, and the tool's `tool_use` blocks get `parsed` the same way:

```ruby
message = client.beta.messages.create(
  model: "claude-sonnet-5-6",
  max_tokens: 1024,
  betas: ["inline-tools-2026-09-15"],
  tools: [GetWeather.new],
  messages: [
    {role: :user, content: "What's 15 * 7?"},
    {role: :system, content: [{type: :tool_addition, tool: {type: :tool_definition, definition: Calculator.new}}]}
  ]
)
```

The tool runner does not call a tool defined this way; it only calls the tools passed in `tools:` or added with `#add_tools`.

## Examples

See example files: `examples/tools*.rb` and `examples/auto_looping*.rb`

# Message Threads (Beta)

A message thread keeps the conversation on the server, so each request sends only the new messages instead of the whole history. `client.beta.messages.thread` takes what `client.beta.messages.create` takes and sends nothing until the first turn.

```ruby
thread = client.beta.messages.thread(
  model: "claude-sonnet-5-6",
  max_tokens: 1024,
  system_: "You are a concise travel guide."
)

reply = thread.send_message({role: :user, content: "Name one thing to see in Lisbon."})
puts reply.content.grep(Anthropic::Models::Beta::BetaTextBlock).first&.text

# Sends this message alone, and continues from the first reply
reply = thread.send_message({role: :user, content: "How do I get there from the airport?"})
```

`thread.tool_runner` runs the tool loop over this thread.

With `resumption` enabled and the `resumption-2026-10-08` beta, a reply can stop before it is complete. To resume it, call `send_message` with no messages. If a runner from `thread.tool_runner` stopped there, call `thread.tool_runner` again instead, and repeat any `add_tools` and `remove_tools` on the new runner.
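
A minimal sketch of resuming by hand. It handles replies that stop at `max_tokens` or `pause_turn` (a response can also stop at the server timeout, and the API does not resume every request); `send_and_resume`, `UNFINISHED_STOP_REASONS` and this `max_resumes` keyword are hypothetical.

```ruby
# Stop reasons for a turn that stopped early.
UNFINISHED_STOP_REASONS = [:max_tokens, :pause_turn].freeze

# Hypothetical helper: returns every reply that makes up the turn, in order.
def send_and_resume(thread, message, max_resumes: 3)
  replies = [thread.send_message(message)]

  max_resumes.times do
    break unless UNFINISHED_STOP_REASONS.include?(replies.last.stop_reason)

    # No messages: continue the turn. The reply holds only the rest of it.
    replies << thread.send_message
  end

  replies
end
```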

Objects you pass aren't copied, and edits to them can reach later requests, including automatic resumes, so give each user their own thread and objects.

If you use a tool runner or might resume by hand, set credentials and MCP servers when you create the thread or runner, not per call. A resume reuses the params and `extra_headers` of the call that stopped, credentials included, for that request only. Pass per-call values again after any failed call or broken stream, or when you pass a token or disable resumption.

Replace each param separately, and `extra_headers` as a whole: pass it to the call that resumes, or set it with `thread.update` (before `thread.tool_runner`, if a runner resumes). Giving `runner.params` the value it already has doesn't replace it. A resume doesn't reuse `fallback_credit_token` or other `request_options`. The API can reject a resume that changes request fields, including which user profile, workspace and MCP servers it uses.

A tool runner that resumes a turn also runs the turn's earlier tool calls, which are not in the message it yields, even ones an earlier runner stopped at with `break`. To choose which calls run, finish the turn with `send_message` instead, then answer its calls in `thread.messages` yourself.

If `send_message` or `stream` fails and `thread.messages` is longer than before the call, the thread kept your message. Call `send_message` with no messages to try again, because sending the message again would repeat it. Otherwise, make the same call again. A call that resumes an earlier call's reply returns only the rest of the turn. The earlier content, including any tool calls to answer, is in `thread.messages`.
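
That retry rule can be sketched as a single retry, assuming the SDK is loaded and that failures raise a subclass of `Anthropic::Errors::Error`. The helper name `send_with_one_retry` is hypothetical.

```ruby
# Hypothetical helper: retries once without sending the message twice.
def send_with_one_retry(thread, message)
  length_before = thread.messages.length
  thread.send_message(message)
rescue Anthropic::Errors::Error # assumption: the failure is one of the SDK's errors
  if thread.messages.length > length_before
    thread.send_message          # the thread kept the message
  else
    thread.send_message(message) # the message was not kept, so repeat the call
  end
end
```

In practice you would likely rescue only the errors that are worth retrying.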

After an automatic resume fails or you leave its stream, trying again starts the call over, so output is billed again and tools can run again. The thread keeps that call's container, and its `system_` and `tools` if it created the thread. Pass its other params again, or the thread's own are used. If the call started that container, use `thread.update` before you try again to set `container` to `nil`, or to just its `skills` if it has any.

Keep files open and unchanged for a retry. With resumption on, the thread rewinds them. With it off, rewind them yourself, or they are sent empty. Pipes can't be rewound, so read them into a string first.
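
A plain Ruby sketch of both precautions for the case where resumption is off. The helpers `rewindable` and `with_rewind` are hypothetical, and the sketch assumes a `StringIO` is accepted wherever you pass the file.

```ruby
require "stringio"

# Hypothetical helper: buffers a pipe in memory and returns seekable IO as is.
def rewindable(io)
  io.pos # raises Errno::ESPIPE for a pipe
  io
rescue Errno::ESPIPE
  StringIO.new(io.read) # assumption: a StringIO is accepted in place of the file
end

# Hypothetical helper: rewinds before every attempt so a retry is not sent empty.
def with_rewind(io, attempts: 2)
  attempts.times do |attempt|
    io.rewind
    return yield(io)
  rescue StandardError
    raise if attempt == attempts - 1 # re-raise after the last attempt
  end
end
```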

## Examples

- [`examples/message_threads.rb`](examples/message_threads.rb) - Message threads

# Resuming a Turn Automatically (Beta)

`BetaAutoResumeMiddleware` finishes turns that stop early, so that one call returns the whole turn. When a response stops at `max_tokens`, the server timeout or `pause_turn`, the middleware sends another request that continues where the response stopped.

```ruby
client = Anthropic::Client.new(middleware: [Anthropic::BetaAutoResumeMiddleware.new(max_resumes: 3)])
```

- `max_resumes` is the maximum number of times to resume one turn. `should_resume` is called each time to decide whether to resume. Pass one or both. A turn that reaches the limit is returned as it is.
- To use other limits for one call, add another instance with `request_options: {middleware: [...]}`. The last one added applies.
- To turn it off for one call, pass `resumption: {type: :disabled}`.
- `max_tokens` and `timeout` apply to each request, not to the whole turn. A request that reaches `timeout` (10 minutes by default, unless it is a stream that has started) is not resumed, so raise it for long turns.
- `usage` is the total of the turn. If more than one model served the turn, `usage` covers only the last one, and `usage.iterations` covers them all.
- If a request that resumes the turn fails, the call raises its error.
- The API does not resume every request, for example one with a small `max_tokens`.
- If a block was cut off and the turn was not resumed, the block is in `incomplete_content`, not `content`.
- `parsed_output` only reads `content`, so it is `nil` for an answer that is still cut off, unless a complete text block comes just before it.
- A [message thread](#message-threads-beta) resumes its turns within the same limits.
- Add it to `middleware` directly. If you wrap it in another middleware, threads do not resume and tool runners ignore its limits.
- It does not apply to requests that set `thread` themselves, to `count_tokens` or to batches. If one of these needs the `resumption-2026-10-08` beta, pass it in `betas`.
- It cannot be combined with `BetaRefusalFallbackMiddleware`. To handle refusals, use the `fallbacks` request param, where it is available. Fallbacks are not tried once a turn resumes. With auto-resume on, a fallback model starts the text again instead of continuing it, so text before a `fallback` block can be repeated after it. To avoid showing it twice, clear the reply's displayed text since the last tool result when that block arrives, and send the history back unchanged. `stream.text` does not include the block, so read the stream's events instead.
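
A minimal sketch of the two per-call overrides, assuming the SDK is loaded, the client already has the middleware, and the call goes through `client.beta.messages.create`. The helper name `create_with_resume_limit` is hypothetical.

```ruby
# Hypothetical helper: overrides the client's auto-resume limit for one call.
# Assumption: the request is made with client.beta.messages.create.
def create_with_resume_limit(client, params, max_resumes:)
  if max_resumes.zero?
    # Turn resumption off for this call only.
    client.beta.messages.create(**params, resumption: {type: :disabled})
  else
    # The last instance added applies, so this one overrides the client's.
    middleware = Anthropic::BetaAutoResumeMiddleware.new(max_resumes: max_resumes)
    client.beta.messages.create(**params, request_options: {middleware: [middleware]})
  end
end
```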

## Examples

- [`examples/auto_resume.rb`](examples/auto_resume.rb) - Resuming a turn automatically

# Structured Outputs

Structured outputs constrain Claude's responses to a specific JSON schema, which makes structured data easier to extract. Use the `output_config` parameter with a `BaseModel` class to define the expected output format.

## Basic Usage

```ruby
class FamousNumber < Anthropic::BaseModel
  required :value, Float
  optional :reason, String, doc: "why is this number mathematically significant?"
end

class Output < Anthropic::BaseModel
  doc "some famous numbers"

  required :numbers, Anthropic::ArrayOf[FamousNumber], min_length: 3, max_length: 5
end

message = anthropic.messages.create(
  model: "claude-sonnet-5-6",
  max_tokens: 1024,
  messages: [{role: "user", content: "give me some famous numbers"}],
  output_config: {format: Output}
)

# Access the parsed output directly
message.parsed_output
# => #<Output numbers=[#<FamousNumber value=3.14159... reason="Pi is the ratio...">...]>
```

The `output_config` parameter accepts:

- `{format: MyModel}` - Pass a `BaseModel` class directly
- `{format: {type: :json_schema, schema: {...}}}` - Pass a raw JSON schema
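
As a sketch of the raw form, here is a hand-written schema with roughly the same shape as `Output`. It is an assumption, not the schema the SDK generates, and it leaves out the array length limits; the constant names are hypothetical.

```ruby
# Hypothetical hand-written schema, approximating the Output model.
FAMOUS_NUMBERS_SCHEMA = {
  type: "object",
  properties: {
    numbers: {
      type: "array",
      items: {
        type: "object",
        properties: {value: {type: "number"}, reason: {type: "string"}},
        required: ["value"], # `reason` is optional
        additionalProperties: false
      }
    }
  },
  required: ["numbers"],
  additionalProperties: false
}.freeze

# Pass this as `output_config:`.
RAW_OUTPUT_CONFIG = {format: {type: :json_schema, schema: FAMOUS_NUMBERS_SCHEMA}}.freeze
```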

## Accessing Parsed Output

When you use `output_config`, the response is automatically parsed and validated against your model. There are two ways to read the result.

### Using `#parsed_output`

The `Message` object provides a convenience method:

```ruby
message.parsed_output  # Returns the parsed model instance or nil
```

### Using `TextBlock#parsed`

You can also access the parsed content directly from the text block:

```ruby
text_block = message.content.grep(Anthropic::Models::TextBlock).last
text_block.parsed  # Returns the parsed model instance
```

If parsing fails, `parsed` will contain `{error: "error message"}`.
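
Because a failure is returned as a value rather than raised, check for it before using the result. A minimal sketch, assuming the SDK is loaded and the format is a `BaseModel` class, so a successful result is never a plain `Hash`; the helper name `parsed_or_raise` is hypothetical.

```ruby
# Hypothetical helper: returns the parsed model or raises with the parse error.
def parsed_or_raise(message)
  parsed = message.content.grep(Anthropic::Models::TextBlock).last&.parsed
  raise "no parsed output in the response" if parsed.nil?

  # Assumption: only a failed parse produces a Hash with an :error key.
  raise "could not parse output: #{parsed[:error]}" if parsed.is_a?(Hash) && parsed.key?(:error)

  parsed
end
```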

## Streaming Structured Outputs

Structured outputs work with streaming. The parsed output is available after the stream completes:

```ruby
stream = anthropic.messages.stream(
  model: "claude-sonnet-5-6",
  max_tokens: 1024,
  messages: [{role: "user", content: "give me some famous numbers"}],
  output_config: {format: Output}
)

# Stream the raw text as it arrives
stream.text.each { |text| print(text) }

# Get the parsed output from the accumulated message
stream.accumulated_message.parsed_output
# => #<Output numbers=[...]>
```

## Token Counting

The `count_tokens` method also supports `output_config`:

```ruby
result = anthropic.messages.count_tokens(
  model: "claude-sonnet-5-6",
  messages: [{role: "user", content: "give me some famous numbers"}],
  output_config: {format: Output}
)
```

## Examples

See example files:

- [`examples/structured_output.rb`](examples/structured_output.rb) - Basic structured output
- [`examples/structured_output_stream.rb`](examples/structured_output_stream.rb) - Streaming structured output

# Microsoft Foundry

`Anthropic::FoundryClient` talks to [Claude in Microsoft Foundry](https://platform.claude.com/docs/en/build-with-claude/claude-in-microsoft-foundry). It has the same interface as `Anthropic::Client`, except for the Models and Message Batches APIs, which Foundry does not serve.

```ruby
anthropic = Anthropic::FoundryClient.new(
  resource: "example-resource", # defaults to ENV["ANTHROPIC_FOUNDRY_RESOURCE"]
  api_key: "my-foundry-api-key" # defaults to ENV["ANTHROPIC_FOUNDRY_API_KEY"]
)

message = anthropic.messages.create(
  model: "claude-sonnet-5-6", # the name of your deployment
  max_tokens: 1024,
  messages: [{role: "user", content: "Hello, Claude"}]
)
```

Requests go to `https://{resource}.services.ai.azure.com/anthropic/`. To use another endpoint, pass `base_url` (or set `ANTHROPIC_FOUNDRY_BASE_URL`) instead of `resource`.

Foundry requires a `Content-Length`, so a file or skill upload is held in memory while it is sent rather than streamed.

## Microsoft Entra ID

Instead of an API key, pass `azure_ad_token_provider`: a callable that returns an access token for the `Anthropic::FoundryClient::ENTRA_ID_SCOPE` scope. It is called on every attempt, including retries, so it should cache the token until it is close to expiry.

```ruby
anthropic = Anthropic::FoundryClient.new(
  resource: "example-resource",
  azure_ad_token_provider: -> { fetch_entra_id_token(scope: Anthropic::FoundryClient::ENTRA_ID_SCOPE) }
)
```
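
A minimal sketch of such a cache. The `CachedTokenProvider` class, the five-minute margin and the `[token, expires_at]` pair returned by the fetch block are all assumptions; adapt them to whatever your Entra ID library returns.

```ruby
# Hypothetical token cache: fetches a new token only when the current one is close to expiry.
class CachedTokenProvider
  REFRESH_MARGIN = 300 # seconds before expiry; an arbitrary choice

  # Assumption: the block returns [token, expires_at], where expires_at is a Time.
  def initialize(clock: -> { Time.now }, &fetch)
    @clock = clock
    @fetch = fetch
    @mutex = Mutex.new
    @token = nil
    @expires_at = nil
  end

  # The mutex keeps concurrent requests from refreshing at the same time.
  def call
    @mutex.synchronize do
      if @token.nil? || @clock.call >= @expires_at - REFRESH_MARGIN
        @token, @expires_at = @fetch.call
      end
      @token
    end
  end
end
```

Create one instance per client and pass it as `azure_ad_token_provider: -> { provider.call }`.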

## Examples

See example files:

- [`examples/foundry.rb`](examples/foundry.rb) - Basic usage with an API key
